Claude Code

Hand Claude a bug fix, test, or multi-day migration. You set its permissions. Steer and review from your desktop, terminal, IDE, Slack, or the web.

Available for macOS, Linux, and Windows.

acme-storefront/Fix the double-charge bug in checkout
We're seeing duplicate charges when customers double-click the pay button. Can you find and fix it?

I can reproduce it: the checkout form fires two POST /charges requests when the button is clicked twice before the first response lands. Tracing where the idempotency key should be.

Root cause: createCharge() generates a new idempotency key per call instead of per checkout session, so the gateway treats the second click as a fresh charge. Fixing that and disabling the button while a charge is in flight.
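
The two-part fix can be sketched as follows. This is a minimal illustration, not the acme-storefront code: FakeGateway, createCheckout, and the key format are hypothetical, and it assumes the gateway ignores a request whose idempotency key it has already seen.

```typescript
// Hypothetical stand-in for a payment gateway that deduplicates by key.
class FakeGateway {
  requests = 0;
  readonly charges = new Map<string, number>();

  async postCharge(idempotencyKey: string, amountCents: number): Promise<void> {
    this.requests += 1;
    // A repeated key is treated as a retry, so no second charge is recorded.
    if (!this.charges.has(idempotencyKey)) {
      this.charges.set(idempotencyKey, amountCents);
    }
  }
}

// Hypothetical helper: one instance per checkout session.
function createCheckout(gateway: FakeGateway, sessionId: string) {
  // The key is derived from the session, not generated on each call.
  const idempotencyKey = `checkout-${sessionId}`;
  let inFlight: Promise<void> | null = null;

  return {
    // The UI can bind the pay button's disabled state to this.
    isBusy: (): boolean => inFlight !== null,

    pay(amountCents: number): Promise<void> {
      // A second click while a charge is pending reuses the same request.
      if (inFlight) return inFlight;
      inFlight = gateway.postCharge(idempotencyKey, amountCents).finally(() => {
        inFlight = null;
      });
      return inFlight;
    },
  };
}
```

The two guards cover different failures: the in-flight check stops the double click in one tab, while the per-session key also covers retries and a second tab submitting the same checkout.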

acme-dashboard/Add a dark mode toggle to settings
Add a dark mode toggle to the settings page. Should remember the choice and follow the system default until they pick one.

There's already a ThemeProvider wrapping the app but it's hard-wired to light. I'll lift the mode into context, persist it to localStorage, and add a Light / Dark segmented control under Settings → Appearance.

src/theme/ThemeProvider.tsx
10export function ThemeProvider({children}: {children: ReactNode}) {
11+ const prefersDark = useMediaQuery('(prefers-color-scheme: dark)')
12 const stored = localStorage.getItem('theme')
13+ const [mode, setMode] = useState(stored ?? (prefersDark ? 'dark' : 'light'))
14 
15+ useEffect(() => {
16+ localStorage.setItem('theme', mode)
17+ }, [mode])
18 
19 return (
20 <ThemeContext.Provider value={{mode, setMode}}>
21 {children}

Done. The Appearance section now has the toggle. Preview's on the right; flip it and the whole app should follow. The reduce-motion and density rows are stubbed so the page doesn't look bare.

#112 · acme-dashboard · claude/settings-dark-mode-Xk4fq · CI
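
The subtle part of the request is following the system default until the user picks a mode. A minimal framework-free sketch of that rule, assuming the same 'theme' storage key; createThemeState and KeyValueStore are hypothetical names.

```typescript
type Mode = 'light' | 'dark';

// Hypothetical interface covering the two localStorage methods used here.
interface KeyValueStore {
  getItem(key: string): string | null;
  setItem(key: string, value: string): void;
}

// Hypothetical helper that keeps the user's choice separate from the system default.
function createThemeState(store: KeyValueStore, systemPrefersDark: () => boolean) {
  return {
    mode(): Mode {
      const stored = store.getItem('theme');
      // A valid stored value means the user has made an explicit choice.
      if (stored === 'light' || stored === 'dark') return stored;
      // Otherwise, read the system preference on every call.
      return systemPrefersDark() ? 'dark' : 'light';
    },

    // Storage is written only here, when the user picks a mode.
    pick(mode: Mode): void {
      store.setItem('theme', mode);
    },
  };
}
```

In a browser, the arguments would be localStorage and () => matchMedia('(prefers-color-scheme: dark)').matches. Writing the resolved mode on first load would record the system default as if the user had chosen it, and later system changes would be ignored.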

Get started with Claude Code

Team

Claude Code for every seat, with self-serve seat management and up to $500 per month in pooled API credits.

$20 per seat / month if billed annually. For teams of 2 to 150.

Enterprise

Everything in Team, plus Claude Security, usage and ROI analytics, role-based access, spend limits, and custom data controls.

Available on Team and Enterprise

  • Code Review
  • Claude Code on web and mobile
  • Claude Cowork
  • Claude Design, Slides, and Docs

Usage limits apply. Prices shown don't include applicable tax. Prices and plans are subject to change at Anthropic's discretion.

What Claude Code can take on

Claude Code builds the plan, asks clarifying questions, and handles work that runs for hours or days.

I'm new to this codebase. Can you explain it to me?

⏺︎ I'll analyze the Excalidraw codebase structure and provide a high-level overview.

⏺︎ Analyze(what: "Excalidraw codebase structure and provide a high-level overview of what it is, its main components, and how they're organized. Focus on understanding the project's purpose, architecture, and key features.")

Excalidraw is an open-source virtual whiteboard application with a hand-drawn style. It's designed for creating diagrams, wireframes, and collaborative drawings.

## Purpose
- Web-based drawing tool with infinite canvas
- Hand-drawn aesthetic with support for shapes, arrows, text
- End-to-end encrypted collaboration
- Works offline as a PWA (Progressive Web App)

## Architecture
The project is organized as a monorepo with these main components:

1. Core Package (packages/excalidraw)
- React component library for embedding Excalidraw in any application
- Handles drawing, rendering, and core functionality
- Uses roughjs for the hand-drawn style
- Includes export capabilities (PNG, SVG)

2. Web Application (excalidraw-app/)
- Full-featured web app at excalidraw.com
- Built on top of the core package
- Adds collaboration features, local storage, sharing

3. Support Packages
- common - Shared utilities and constants
- element - Element manipulation and type definitions
- math - Mathematical functions for drawing
- utils - General utility functions

4. Examples
- Integration examples (Next.js, browser script)
- Shows how to embed Excalidraw in different environments

5. Documentation (dev-docs/)
- API documentation
- Integration guides
- Component documentation

## Key Features
- Real-time collaboration with end-to-end encryption
- Export to various formats (PNG, SVG, JSON)
- Customizable drawing tools (rectangle, circle, arrows, freehand)
- Dark mode support
- Localization
- Library of shapes and components
- Arrow bindings and labels
- Image support

## Technology Stack
- React for UI
- TypeScript for type safety
- Firebase for collaboration backend
- Jotai for state management
- Vite for development and building
- IndexedDB/LocalStorage for offline storage

The architecture allows for both using Excalidraw as a component in other applications and as a standalone web application with additional features.
  • Code onboarding

    Claude Code maps and explains large codebases in a few seconds. It uses agentic search to understand project structure and dependencies, so you don't have to select context files by hand.

  • Turn issues into PRs

    Stop bouncing between tools. Claude Code works with GitHub, GitLab, and your command line tools to read issues, write code, run tests, and open pull requests. For Team and Enterprise plans using GitHub, Code Review checks pull requests for bugs, and Claude Ship (beta) helps get them ready to merge.

  • Run multi-hour refactors and migrations

    Claude Code is designed to follow imports across the repo, run your tests, and keep going when something breaks, checking with you when it needs a decision.
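
To show what following imports means for a refactor, here is a minimal sketch that finds every file affected by a change using a breadth-first walk over the reversed import graph. It is not how Claude Code is implemented: parseImports and affectedBy are hypothetical, and it assumes a flat directory where files are keyed by module name and imported as './name'.

```typescript
// Hypothetical helper: extracts same-directory module names from "from './x'" clauses.
function parseImports(source: string): string[] {
  const names: string[] = [];
  const pattern = /from\s+['"]\.\/([^'"]+)['"]/g;
  let match: RegExpExecArray | null;
  while ((match = pattern.exec(source)) !== null) {
    names.push(match[1]);
  }
  return names;
}

// Hypothetical helper: lists files that depend on `changed`, directly or transitively.
function affectedBy(changed: string, files: Record<string, string>): string[] {
  // Reverse the edges: dependency -> files that import it.
  const importers = new Map<string, string[]>();
  for (const [file, source] of Object.entries(files)) {
    for (const dep of parseImports(source)) {
      importers.set(dep, [...(importers.get(dep) ?? []), file]);
    }
  }

  // Breadth-first search; `seen` keeps import cycles from looping forever.
  const seen = new Set<string>([changed]);
  const queue = [changed];
  while (queue.length > 0) {
    const current = queue.shift() as string;
    for (const importer of importers.get(current) ?? []) {
      if (!seen.has(importer)) {
        seen.add(importer);
        queue.push(importer);
      }
    }
  }

  seen.delete(changed);
  return Array.from(seen).sort();
}
```

The returned list is a reasonable set of files to re-check and re-test after an edit. A real repository would also need nested paths, aliases, and dynamic imports resolved.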

Meets you where you code

Claude Code
Opus · Claude Max
~/acme/apps
the login test fails in CI, can you fix it?
Bash(gh run view 482136 --log-failed)
FAIL login.test.ts: 401 Unauthorized
Update(src/auth/request.ts)
Added 1 line, removed 1 line
41 async function request(url) {
42 - const { token } = session
42 + const { token } = await refresh(session)
43 return fetch(url, withAuth(token))
44 }
The token expired mid-test. It now refreshes first.
✻︎ Baked for 14s
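
The session doesn't show refresh() itself. A minimal sketch of one way it could work, assuming the session records an expiry time; AuthSession, makeRefresh, renew, and the 30-second margin are all hypothetical.

```typescript
// Hypothetical session shape; expiresAt is milliseconds since the epoch.
interface AuthSession {
  token: string;
  expiresAt: number;
}

// Assumed safety margin so a token doesn't expire while a request is in transit.
const MARGIN_MS = 30_000;

function needsRefresh(session: AuthSession, nowMs: number): boolean {
  return session.expiresAt - nowMs <= MARGIN_MS;
}

// `renew` is a hypothetical call to the auth server; `now` is injectable for tests.
function makeRefresh(renew: () => Promise<AuthSession>, now: () => number = Date.now) {
  return async function refresh(session: AuthSession): Promise<AuthSession> {
    if (needsRefresh(session, now())) {
      // Update the shared session in place so later requests see the new token.
      Object.assign(session, await renew());
    }
    return session;
  };
}
```

A still-valid token costs no extra round trip. Concurrent requests on an expired session would each call renew in this sketch, so a production version might share one pending renewal.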

Start in your terminal

Claude Code runs directly in your terminal, works with your CLI tools, and sits alongside popular IDEs.

apps
can you add tests for @localizationUtils.ts?
Read src
Write src
import { getSymbol } from './localizationUtils';

describe('getSymbol', () => {
  it('finds the symbol for a code', () => {
    expect(getSymbol('EUR')).toBe('€');
  });
});
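
The file under test isn't shown. A minimal sketch of a getSymbol that would satisfy this test, assuming it maps currency codes to symbols; the table contents and the fallback behavior are assumptions.

```typescript
// Hypothetical lookup table; the real file may list different currencies.
const SYMBOLS = new Map<string, string>([
  ['EUR', '€'],
  ['GBP', '£'],
  ['JPY', '¥'],
  ['USD', '$'],
]);

// Assumed behavior: case-insensitive lookup that falls back to the code itself.
function getSymbol(code: string): string {
  const normalized = code.toUpperCase();
  return SYMBOLS.get(normalized) ?? normalized;
}
```

In localizationUtils.ts the function would be exported so the test can import it. Unknown codes and lowercase input are natural cases for further tests.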

Integrate with your editor

A native extension for VS Code (also available in Cursor and Devin Desktop), and a terminal plugin for JetBrains IDEs.

Fix menu focus
The Tab key skips the menu. Can you fix it?
Edited a file
Fixed. Tab reaches every link, and Escape closes the menu.
The mobile menu has the same bug. Fix it too?

Access anywhere

Open Claude Code from your browser, the mobile app, or Claude on desktop to run tasks in parallel or code on the go.

Kick off coding tasks in Slack

What developers are saying

  • “Claude Code has dramatically accelerated our team's coding efficiency. I can now write EDA code in a notebook—pulling data, training a model, and evaluating it with basic metrics—and then ask Claude to convert that into a Metaflow pipeline. This process saves 1-2 days of routine (and often boring!) work per model.”

    Anton Biryukov, Staff Software Engineer

  • “With Claude, we're not just automating customer service—we're elevating it to truly human quality. This lets support teams think more strategically about customer experience and what makes interactions genuinely valuable.”

    Fergal Reid, VP of AI

  • “Claude Code is moving our team up a level: we decide what needs to happen, and smooth the process so it can build and verify end-to-end. A big part of my job now is to keep as many instances of Claude Code busy as possible.”

    Simon Last, Co-founder

Connects with your favorite command line tools

Your terminal is where real work happens. Claude Code connects with the tools you use for deployment, databases, monitoring, and version control. Rather than adding another interface to juggle, it works through your existing stack.

FAQ

You can access Claude Code with a Claude Pro, Max, or Ultra plan, a Team or Enterprise plan, or a Claude Console account. Download Claude Code and sign in with your Claude or Console credentials.

Claude Code can handle routine work like bug fixes and testing, as well as long-running, asynchronous jobs like refactors and new features.

You set the direction as the architect and orchestrator, and Claude Code does the work. Describe what you want and it plans, writes code, runs tests, and opens pull requests. It can work on several tasks at once and surfaces the decisions it needs from you to keep going.
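
That division of labor can be pictured as a retry loop with a human checkpoint. This is a conceptual sketch, not Claude Code's implementation: Outcome, runTask, attempt, askUser, and the attempt limit are all hypothetical.

```typescript
// Hypothetical result of one round of editing code and running tests.
type Outcome =
  | { kind: 'passed' }
  | { kind: 'failed'; log: string }
  | { kind: 'question'; text: string };

// Returns true once tests pass, or false if the assumed attempt limit is reached.
function runTask(
  attempt: (context: readonly string[]) => Outcome,
  askUser: (question: string) => string,
  maxAttempts = 5,
): boolean {
  const context: string[] = [];
  for (let i = 0; i < maxAttempts; i++) {
    const outcome = attempt(context);
    if (outcome.kind === 'passed') return true;
    if (outcome.kind === 'failed') {
      // Test failures feed the next attempt without involving the user.
      context.push(`test failure: ${outcome.log}`);
    } else {
      // Only open decisions are sent to the user.
      context.push(`decision: ${askUser(outcome.text)}`);
    }
  }
  return false;
}
```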

Claude Code runs in your terminal and works alongside your preferred IDE and development tools, so you don't have to change your workflow. It can also extend what it can do by calling command line tools (like Git) and MCP servers (like GitHub).
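
A minimal sketch of what registering MCP servers can look like, assuming a project-level .mcp.json file with a top-level mcpServers map. Check the current docs for the exact schema; the server names, script path, and URL are placeholders.

```typescript
// Assumed shapes: a local process started by command, or a remote HTTP endpoint.
type McpServer =
  | { command: string; args: string[] }
  | { type: 'http'; url: string };

const mcpConfig: { mcpServers: Record<string, McpServer> } = {
  mcpServers: {
    // Hypothetical local server launched as a child process.
    'local-tools': { command: 'node', args: ['./tools/mcp-server.js'] },
    // Hypothetical remote server; the URL is a placeholder.
    'issue-tracker': { type: 'http', url: 'https://example.com/mcp' },
  },
};

// Serialize to the JSON text that would be saved as .mcp.json.
const mcpJson = JSON.stringify(mcpConfig, null, 2);
console.log(mcpJson);
```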

Claude Code is designed to work within limits you set. Permission modes, allow and deny rules, and hooks decide what runs with or without your approval. In auto mode, safeguards check higher-risk actions before they run and block the ones they flag. In independent evaluation, neither we nor external red teams were able to demonstrate a successful prompt injection attack against Claude Code in auto mode. Auto mode relies on classification systems and does not eliminate risk.
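
To show how allow and deny rules can combine, here is a minimal sketch in which deny rules take precedence over allow rules, as they do in Claude Code. The Rule shape, prefix matching, and decide function are hypothetical and are not Claude Code's rule syntax.

```typescript
type Decision = 'allow' | 'deny' | 'unmatched';

// Hypothetical rule: matches a tool name and the start of its input.
interface Rule {
  tool: string;
  prefix: string;
}

interface Policy {
  allow: Rule[];
  deny: Rule[];
}

function decide(policy: Policy, tool: string, input: string): Decision {
  const matches = (rule: Rule): boolean =>
    rule.tool === tool && input.startsWith(rule.prefix);

  // Deny is checked first, so it overrides any allow rule.
  if (policy.deny.some(matches)) return 'deny';
  if (policy.allow.some(matches)) return 'allow';
  // Neither list matched this call.
  return 'unmatched';
}

// Example policy: permit git in general, but never a push.
const examplePolicy: Policy = {
  allow: [{ tool: 'Bash', prefix: 'git ' }],
  deny: [{ tool: 'Bash', prefix: 'git push' }],
};
```

Checking deny first lets a narrow block carve an exception out of a broad allowance. Plain prefix matching is too loose for real shell input, since a chained command can start with an allowed prefix.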

Claude Code works on macOS, Linux, and Windows. See full system requirements.

When used with a Claude Console account, Claude Code consumes API tokens at standard API pricing.
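
As a rough sketch of token-based billing, assuming separate input and output prices quoted per million tokens and ignoring caching or other adjustments (all symbols here are illustrative):

$$
C = \frac{T_{\text{in}}\, p_{\text{in}} + T_{\text{out}}\, p_{\text{out}}}{10^{6}}
$$

Here $C$ is the cost of a session, $T_{\text{in}}$ and $T_{\text{out}}$ are its total input and output tokens, and $p_{\text{in}}$ and $p_{\text{out}}$ are the per-million-token prices for the chosen model.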

Pro, Max, Ultra, Team, and Enterprise users can access Claude Code in the Claude desktop app.

Fast mode is a high-speed configuration for select Claude models, delivering lower-latency responses at a higher cost per token. You can use it in Claude Code:

  • On consumption-based plans.
  • Via usage credits for users on subscription plans.

See the docs for supported models and pricing.