Claude Duet (Research preview)

Get back to what needs you

Claude Duet is a proactive agent that understands what needs your attention. It takes on tasks of all sizes, keeps working while you’re away, and waits for your OK when it matters.

Powered by Opus 5.5. Available on Pro and Max plans in the US.

Built for judgment

  • Claude Duet briefs you every morning, drafts next steps, then goes quiet until something needs you.

  • Send a message and it sets up a meeting or builds a dashboard, then shares the result when it’s done.

  • The memory, skills, and apps you use in the Claude app are available from your first message, all in one thread.

Safe, secure, private

  • Claude Duet asks you before sensitive operations like sending messages or making payments.

  • Approvals, logins, and safety checks run on your own cloud computer, so sensitive details stay private.

  • You can see what Claude Duet has done for you and what it is doing now, and you can steer it.

Claude Duet is a helpful, proactive agent that you hand work to through messages. Tell it what you need and it works on its own computer in the cloud, using the apps you connect. It messages you when it is done or needs a decision from you. Although it’s always on, it uses good judgment about when to reach out and what can wait.

Message Claude Duet in the app as you would a teammate you trust, by text or voice, with no prompts or setup. Your history stays in one thread. It remembers what you said before and returns finished work, like a doc, sheet, or deck, for your review.

Claude Duet uses your Claude account, including memory, skills, and connectors. The Claude app waits for you to open a chat, where you work on something alongside Claude. Claude Duet, by contrast, comes to you. It tells you what needs your attention each morning, takes the tasks you hand it by message, and reaches out when one is done or needs your approval.

Claude Duet can send a morning brief, flag what needs you in your inbox and calendar, and draft replies for you to approve. It also takes on some of the work of running a business, like finding unpaid invoices and drafting the reminders, preparing payroll for you to review, and getting contracts ready to send. It can put together a brief, deck, or dashboard too.

Claude Duet is a research preview, available by waitlist to Claude Pro and Max subscribers in the US. Team and Enterprise plans are not included yet.

During the research preview, Claude Duet shares your plan’s usage limits with the rest of Claude, but it uses them differently than a typical conversation does. Its background checks count toward those limits. Larger tasks, like building a financial model or a deck, require more model turns and background work, so they use more of those limits.

Claude Duet is a standalone app for iOS and Android. On a computer, you can open it on the web at claude.ai.

Claude Duet is a research preview. It may misread a thread or misjudge what’s urgent, and it can miss something that arrives between its check-ins with you.