Webinar (on demand)

Claude Security

Putting Claude to work for defenders.

Claude Security

From scan to fix, done seamlessly

Claude scans your codebase with Claude Mythos 5.1, validates findings, and suggests patches you can review and approve. Available in public beta for Claude Enterprise.

How teams use Claude Security

Claude reasons through your code like a skilled security researcher. It understands context, traces data flows, and catches vulnerabilities that pattern-matching tools miss. Then it suggests a fix.

Scan your code in parallel

Claude Security understands context, traces data flows across files, and identifies complex, multi-component vulnerability patterns that traditional scanners might not detect.
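
To see why cross-file tracing matters, here is a minimal sketch that follows untrusted input through a hand-written data-flow graph. It uses a plain breadth-first search as a stand-in for the idea and does not describe how Claude Security works internally. All file names, symbols, and the tainted_paths helper are hypothetical.

```python
from collections import deque

# Hypothetical graph: "file:symbol" -> the places its value flows into.
FLOWS = {
    "routes.py:name_arg": ["service.py:find_user"],
    "service.py:find_user": ["db.py:build_query"],
    "db.py:build_query": ["db.py:execute_sql"],
    "routes.py:page_arg": ["utils.py:parse_int"],
    "utils.py:parse_int": ["db.py:execute_sql"],
}
SOURCES = ["routes.py:name_arg", "routes.py:page_arg"]  # untrusted input
SINKS = {"db.py:execute_sql"}                           # dangerous operation
SANITIZERS = {"utils.py:parse_int"}                     # assumed to make input safe


def tainted_paths(flows, sources, sinks, sanitizers):
    """Return one shortest unsanitized path per reachable source/sink pair."""
    paths = []
    for source in sources:
        queue = deque([[source]])
        seen = {source}
        while queue:
            path = queue.popleft()
            node = path[-1]
            if node in sinks:
                paths.append(path)
                continue
            for nxt in flows.get(node, []):
                # Stop at sanitizers and skip nodes already visited.
                if nxt not in seen and nxt not in sanitizers:
                    seen.add(nxt)
                    queue.append(path + [nxt])
    return paths


for found in tainted_paths(FLOWS, SOURCES, SINKS, SANITIZERS):
    print(" -> ".join(found))
```

In this toy graph, only name_arg reaches the SQL call unsanitized, and its path crosses three files, so no single file shows the whole problem.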

Validate findings

Every finding goes through an adversarial verification pass. Claude challenges its own results before surfacing them. More real issues get reported, and fewer false positives waste analyst time.
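
One way to picture adversarial verification is as a filter: try to refute each candidate finding, and surface only the ones that survive. The rough sketch below assumes three simple yes-or-no challenges. The Candidate fields, the challenge list, and the verify helper are hypothetical and are not the checks Claude actually runs.

```python
from dataclasses import dataclass


@dataclass
class Candidate:
    # Hypothetical fields describing an unverified finding.
    title: str
    reachable: bool
    attacker_controlled: bool
    sanitized: bool


# Assumed challenges: each returns True when it refutes the finding.
CHALLENGES = [
    ("code path is unreachable", lambda c: not c.reachable),
    ("input is not attacker-controlled", lambda c: not c.attacker_controlled),
    ("input is already sanitized", lambda c: c.sanitized),
]


def verify(candidates):
    """Split candidates into survivors and (candidate, reasons) rejections."""
    confirmed, rejected = [], []
    for candidate in candidates:
        reasons = [name for name, refutes in CHALLENGES if refutes(candidate)]
        if reasons:
            rejected.append((candidate, reasons))
        else:
            confirmed.append(candidate)
    return confirmed, rejected


confirmed, rejected = verify([
    Candidate("SQL injection in search", True, True, False),
    Candidate("Path traversal in unused helper", False, True, False),
])
print([c.title for c in confirmed])
```

Recording the reason for each rejection makes the filter auditable: a reviewer can check why a candidate was dropped.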

Review and patch

Claude detects issues and proposes fixes. Every finding includes a recommended patch for teams to review and approve. Fix vulnerabilities quickly rather than adding them to a growing backlog.
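
As an illustration of the kind of change a reviewer might approve, this sketch pairs a SQL injection flaw with a small fix that keeps the function's shape. It is a hand-written example rather than Claude Security output, and the table and function names are hypothetical.

```python
import sqlite3


def make_db():
    # Hypothetical in-memory table with two users.
    conn = sqlite3.connect(":memory:")
    conn.execute("CREATE TABLE users (name TEXT)")
    conn.executemany("INSERT INTO users VALUES (?)", [("alice",), ("bob",)])
    return conn


def find_user_vulnerable(conn, name):
    # Flaw: the input is spliced into the SQL text, so it can rewrite the query.
    query = f"SELECT name FROM users WHERE name = '{name}'"
    return conn.execute(query).fetchall()


def find_user_patched(conn, name):
    # Fix: a bound parameter is treated as data, never as SQL.
    query = "SELECT name FROM users WHERE name = ?"
    return conn.execute(query, (name,)).fetchall()


db = make_db()
payload = "x' OR '1'='1"
print(find_user_vulnerable(db, payload))  # leaks every row
print(find_user_patched(db, payload))     # matches nothing
```

Both versions return the same result for ordinary input, so the reviewer can focus on how each handles a malicious value.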

The Claude Security plugin for Claude Code is now in beta.

Scan, validate, and patch directly in Claude Code while keeping all code inside your environment.

Built for security teams, used by Anthropic

Transparency and visibility

See details about every finding: the vulnerability, why it matters, and the proposed fix

Targeted patches

Suggested fixes that maintain your code's structure and style

Fits your existing workflow

Push findings via webhooks to Slack or Jira, export for audit, and schedule recurring scans

Full remediation control

Teams stay in control: every patch requires human review and approval

Powered by Claude Mythos 5.1

Scan your codebase with our most cyber-capable model

FAQ

Admins can enable Claude Security in the admin console. See the getting started guide for setup steps.

The Claude Security plugin is now available in beta for all Claude Code users.

Claude Security scans now run on Claude Mythos 5.1 for all Enterprise customers. You get Mythos-quality vulnerability findings without needing direct access to the model.

Connect a GitHub repository and Claude Security scans it with Claude Mythos 5.1. Validated findings come back with confidence ratings and suggested patches. You can open them in Claude Code on the web and fix the issues using the models available in your account.

Scans powered by Claude Mythos 5.1 are available only in the Claude Security app on Claude.ai. The Claude Security plugin for Claude Code uses only the models available in your Claude Code account.

Claude can make mistakes, so you should always review proposed patches before applying them, especially for critical systems.

Claude Security focuses on high-severity vulnerabilities, including memory corruption, injection flaws, authentication bypasses, and complex logic errors that pattern-matching tools typically miss. It's particularly effective at finding context-dependent vulnerabilities that require understanding code across multiple files.
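
A simple, hypothetical example of a context-dependent logic error is a missing ownership check. In the sketch below, the vulnerable handler confirms that someone is logged in but never confirms that the invoice belongs to them. The data, session format, and function names are all assumptions for illustration.

```python
# Hypothetical data store keyed by invoice ID.
INVOICES = {
    1: {"owner": "alice", "total": 120},
    2: {"owner": "bob", "total": 75},
}


def require_login(session):
    """Return the current user, or reject anonymous requests."""
    if "user" not in session:
        raise PermissionError("login required")
    return session["user"]


def get_invoice_vulnerable(session, invoice_id):
    # Flaw: any logged-in user can read any invoice.
    require_login(session)
    return INVOICES[invoice_id]


def get_invoice_patched(session, invoice_id):
    # Fix: enforce the assumed rule that only the owner may read an invoice.
    user = require_login(session)
    invoice = INVOICES[invoice_id]
    if invoice["owner"] != user:
        raise PermissionError("not your invoice")
    return invoice


print(get_invoice_vulnerable({"user": "alice"}, 2))  # alice reads bob's invoice
```

Each line of the vulnerable handler looks harmless on its own. The flaw appears only once you know the business rule about who may see an invoice.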

Traditional tools often rely on rule-based pattern matching, which catches known vulnerability patterns but can produce high false-positive rates and miss complex issues. Claude Security reasons through your code like a security researcher. It can read Git history, trace data flows, and understand business logic to find real vulnerabilities and generate real fixes.
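
Both weaknesses of pattern matching can show up in a single rule. This deliberately naive sketch flags any f-string passed straight to an execute call. The regular expression and the two snippets are hypothetical, and real rule-based scanners are usually more sophisticated.

```python
import re

# Assumed toy rule: flag an f-string passed directly to execute().
RULE = re.compile(r"""execute\(\s*f["']""")


def flags(snippet):
    """Return True if the toy rule matches the source snippet."""
    return RULE.search(snippet) is not None


# Safe: TABLE is a hard-coded constant, but the rule still fires.
safe_code = '''
TABLE = "users"
cur.execute(f"SELECT name FROM {TABLE}")
'''

# Unsafe: user input is concatenated first, so the rule never sees it.
unsafe_code = '''
sql = "SELECT name FROM users WHERE name = '" + user_input + "'"
cur.execute(sql)
'''

print(flags(safe_code))    # True (false positive)
print(flags(unsafe_code))  # False (missed vulnerability)
```

Telling the two cases apart requires knowing where each value comes from, which is what data-flow tracing provides.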

Claude Security is built to feed into the tools your team already uses. Send findings to Slack, Jira, or any ticketing system via webhooks, or export results as CSV or Markdown for tracking and audit. Documented dismissals carry forward, so triage decisions made in Claude Security stay visible wherever your team works.

You can scope a scan to a specific directory, and you can schedule recurring scans for ongoing coverage without starting each one manually.
