Claude Ship

PRs that keep up with your code

Open a pull request and get back to building. Claude can now review pull requests, handle fixes, and apply your team’s approval policy, so developers spend their time on what needs human judgment.

Claude Ship is available in beta on Claude Team and Enterprise plans.

  • “We have had numerous cases where Claude Code Review caught real issues before a human reviewer got to the pull request, and PR Steward helped the contributor fix them. Our reviewers were already using Claude Code to keep up with the volume, so having Code Review, PR Steward and Claude Approvals start automatically when a pull request opens makes that simpler. We keep a human in the loop, and the human’s time now goes to the changes that need it.”

  • “PR Steward is helping teams in our pilot spend less time working through code review feedback and more time building. We can tailor it to our teams’ processes, including how it suggests changes and organizes feedback. That flexibility has made it a useful part of the development workflow.”

Put Claude Ship to work after a pull request opens. It reviews the code, works on bugs and failing checks, and then brings in your team to sign off where your policy calls for it.

Code Review

Code review your team can trust

Code Review uses multiple agents to find bugs that can break production. It posts findings that state the problem, the trigger, and the fix in a few sentences.

  • Quick, standard, and deep review levels by repo
  • Findings ranked Important, Nit, or Pre-existing
  • Tune what gets flagged with REVIEW.md
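
To picture what a ranked finding holds, here is a minimal sketch. The three ranks and the problem, trigger, and fix parts come from the description above. The Finding class, the sort order, the output format, and the sample findings are hypothetical and do not reflect how Code Review stores or posts its results.

```python
from dataclasses import dataclass

# Assumption: Important sorts first and Pre-existing sorts last.
RANK_ORDER = {"Important": 0, "Nit": 1, "Pre-existing": 2}


@dataclass(frozen=True)
class Finding:
    """Hypothetical shape of one finding."""
    rank: str
    problem: str
    trigger: str
    fix: str


def format_findings(findings: list[Finding]) -> list[str]:
    """Sort findings by rank and render each one as a single line."""
    ordered = sorted(findings, key=lambda f: RANK_ORDER[f.rank])
    return [
        f"[{f.rank}] {f.problem} Trigger: {f.trigger} Fix: {f.fix}"
        for f in ordered
    ]


# Made-up findings for illustration only.
sample = [
    Finding("Nit", "Name is unclear.", "Reading the loop.", "Rename the variable."),
    Finding("Important", "Division by zero.", "An empty list.", "Return early."),
]
lines = format_findings(sample)
for line in lines:
    print(line)
```

Keeping the trigger separate from the problem helps a reader reproduce the bug before deciding whether to accept the fix.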

PR Steward (Beta)

Red PRs back to green

PR Steward works on review feedback, failing checks, and merge conflicts in the cloud, so review doesn’t wait for a developer to come back. PR Steward is designed to leave approving and merging to your team. Use branch protection to require the approvals you want before anything merges.

  • Acts on feedback from Code Review, other review tools, and human reviewers
  • Keeps pull requests up to date as the main branch changes
  • Starts on its own, or only when a developer asks
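
The split between fixing and approving can be sketched as a small planning step. This is a rough model of the two ways PR Steward starts: on its own, or in Manual mode, only when a developer asks. The PullRequest fields, the plan_work function, and the task order are hypothetical, not PR Steward’s internals.

```python
from dataclasses import dataclass, field


@dataclass
class PullRequest:
    """Hypothetical view of the state a steward agent might look at."""
    feedback: list[str] = field(default_factory=list)
    failing_checks: list[str] = field(default_factory=list)
    has_conflicts: bool = False
    behind_main: bool = False
    developer_asked: bool = False


def plan_work(pr: PullRequest, manual_mode: bool) -> list[str]:
    """Return the tasks to work on. Approving and merging are never included."""
    # In Manual mode, do nothing until a developer asks.
    if manual_mode and not pr.developer_asked:
        return []

    tasks = []
    if pr.has_conflicts:
        tasks.append("resolve merge conflicts")
    elif pr.behind_main:
        tasks.append("update from main")
    tasks += [f"fix check: {name}" for name in pr.failing_checks]
    tasks += [f"address feedback: {note}" for note in pr.feedback]
    return tasks


pr = PullRequest(
    feedback=["handle empty input"],
    failing_checks=["unit-tests"],
    behind_main=True,
)
print(plan_work(pr, manual_mode=False))
print(plan_work(pr, manual_mode=True))
```

The sketch only leaves merging out of its own task list. Branch protection is what enforces the required approvals.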

Approvals (Beta)

Your rules decide who signs off

Write your policy as a file in your repo. Claude can approve routine changes where your policy allows, and riskier ones can wait for the people you name.

  • Go beyond file paths with classifiers you define
  • Set how many people each change needs
  • Require a person on sensitive code, and choose whether the author counts

Add one agent at a time, starting on one repo.

Start with Code Review

Connect a GitHub repo and set a monthly spend limit. See your average cost per review, then add more repos.
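
A quick way to turn that average into a rollout plan is sketched here, assuming new repos see a similar cost per review and a similar review volume. The function name is hypothetical, and every number is a placeholder, not a real price.

```python
def repos_within_limit(
    review_costs_cents: list[int],
    reviews_per_repo: int,
    monthly_limit_cents: int,
) -> int:
    """Estimate how many similar repos fit under a monthly spend limit."""
    average = sum(review_costs_cents) / len(review_costs_cents)
    cost_per_repo = average * reviews_per_repo
    # Round down so the estimate stays under the limit.
    return int(monthly_limit_cents // cost_per_repo)


# Placeholder values for illustration only, in cents.
pilot_costs = [400, 600, 500]
fits = repos_within_limit(pilot_costs, reviews_per_repo=30, monthly_limit_cents=50_000)
print(fits)
```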

Add PR Steward

Start in Manual mode, where PR Steward runs only when a developer comments to start it. Turn it on by default once your team trusts it.

Add your approval policy and expand across your organization

Start in observe mode, where Claude Approvals posts its decision but approves nothing. When its decisions match your reviewers’, enforce the policy, require the check in GitHub, and add more repos.
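
One way to judge whether observe mode matches your reviewers is sketched here, assuming you record both decisions for each pull request yourself. The ready_to_enforce function, the 95% threshold, and the 20-sample minimum are hypothetical choices, not product defaults.

```python
def ready_to_enforce(
    decisions: list[tuple[bool, bool]],
    min_samples: int = 20,        # Assumption: adjust for your team.
    min_agreement: float = 0.95,  # Assumption: adjust for your team.
) -> bool:
    """Each pair is (claude_would_approve, reviewers_approved)."""
    if len(decisions) < min_samples:
        return False
    agreement = sum(claude == human for claude, human in decisions) / len(decisions)
    # Cases where Claude would approve a change that reviewers did not.
    too_lenient = sum(claude and not human for claude, human in decisions)
    return agreement >= min_agreement and too_lenient == 0


# Made-up logs: one disagreement in each, in opposite directions.
cautious = [(True, True)] * 24 + [(False, True)]
lenient = [(True, True)] * 24 + [(True, False)]
print(ready_to_enforce(cautious))
print(ready_to_enforce(lenient))
```

The two kinds of disagreement carry different risks. An overly cautious decision leaves a change waiting for a person, while an overly lenient one would approve a change your reviewers held back, so the sketch tolerates only the first.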

Not an admin? Start your own pull requests in Claude Code with /ship

Run /ship in Claude Code on a change you’ve made. Claude reviews your change and works on feedback and failing checks to help get it ready to merge. What can merge depends on your permissions and your repository’s branch rules. When your team wants this under one policy, an admin can turn on Claude Ship.

Claude Code for Enterprise

Security, admin controls, and spend management for engineering orgs.

Claude Ship helps automate pull requests on GitHub. Three agents do the work: Code Review, PR Steward, and Claude Approvals. They can review PRs, work on fixes, and approve the ones that your team’s policy allows, whether a person or a coding agent wrote the code. Claude Ship uses AI and may miss bugs, security vulnerabilities, or other issues.

Claude Code helps a developer write code. Claude Ship works after the pull request opens, in the repos where you turn it on. You don’t need Claude Code to use Claude Ship.

You don’t have to turn on all three agents. You adopt each one separately, repo by repo. There is one dependency: an approval policy that uses Claude’s review also runs Code Review on that repo.

Nothing changes until you add one of the new agents. PR Steward stays off until an admin turns it on, and Claude Approvals runs only on repos with a policy file. If that policy uses Claude’s review, the policy decides when Code Review runs on that repo, and those Code Reviews are billed, even in observe mode.
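
The rules for which agents run on a repo can be summarized in a short sketch. The conditions follow the text above. The Policy class, the active_agents function, and its parameters are hypothetical names, not real settings.

```python
from dataclasses import dataclass
from typing import Optional


@dataclass(frozen=True)
class Policy:
    """Hypothetical summary of a repo's policy file."""
    uses_claude_review: bool
    mode: str  # Assumption: "observe" or "enforce".


def active_agents(
    code_review_on: bool,
    steward_on: bool,
    policy: Optional[Policy],
) -> set[str]:
    agents = set()
    if code_review_on:
        agents.add("Code Review")
    if steward_on:
        agents.add("PR Steward")
    if policy is not None:
        agents.add("Claude Approvals")
        # The mode is deliberately not checked: observe mode also runs reviews.
        if policy.uses_claude_review:
            agents.add("Code Review")
    return agents


observing = Policy(uses_claude_review=True, mode="observe")
print(sorted(active_agents(False, False, observing)))
```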

Your team decides who approves, in the policy file. The file says which changes need a person, how many people, and whether Claude’s approval counts.

Claude Ship is available to Claude Team and Enterprise customers using GitHub. It’s not available to organizations with Zero Data Retention, the HIPAA configuration, or customer-managed encryption keys. Find more detailed information in our documentation.

Claude Ship pricing is usage-based. Admins can set spend limits for Code Review and PR Steward. To estimate your costs, set limits first and then pilot on a few repos. Claude Approvals has no base charge, but classifiers in a policy are billed on the tokens they use, and a policy that uses Claude’s review triggers a billed Code Review, even in observe mode.
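
The cost components can be added up in a rough monthly estimate. The function, its parameters, and all amounts are placeholders, not published prices.

```python
def estimate_monthly_cents(
    direct_reviews: int,
    policy_reviews: int,
    cents_per_review: int,
    steward_usage: int,
    classifier_usage: int,
) -> int:
    # A policy that uses Claude's review triggers a billed Code Review, even in observe mode.
    review = (direct_reviews + policy_reviews) * cents_per_review
    # Claude Approvals has no base charge, so only classifier usage appears here.
    return review + steward_usage + classifier_usage


# Placeholder values for illustration only, in cents.
total = estimate_monthly_cents(
    direct_reviews=40,
    policy_reviews=20,
    cents_per_review=500,
    steward_usage=12_000,
    classifier_usage=600,
)
print(f"${total / 100:.2f}")
```

Tracking policy-triggered reviews as their own input makes it easier to see how much of the bill comes from running a policy in observe mode.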