Claude Cowork
The work behind your best work
Claude Cowork completes tasks you can steer from anywhere. Give it a goal, and it works across your files and tools. You come back to polished work for your review.
Claude Cowork is now part of Claude, though some organizations still have it separately. Just ask for what you need. When a task calls for working with your files, Claude brings in Cowork’s capabilities automatically.
Claude Cowork takes on your tasks
Claude works directly in the folders and tools you choose, runs your task, and delivers the work for review. No need to copy from a chat or paste into files.
Say what, not how
Tell Claude what you need, not how. It opens browsers for web tasks and takes over your screen only when it has to.
See the work as it happens
Claude shows each step: the files it opens, tools it uses, and choices it makes. Follow along from anywhere, and redirect it if you need to.
Your work follows you
Claude Cowork runs on web, desktop, and mobile, and it's the same Claude wherever you work. Start at your desk and pick it up on your phone.
Claude works when you don’t
Close your laptop and it keeps going. Schedule a task on any cadence, and it runs unattended. You come back to your deck, spreadsheet, or research.
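To make "cadence" concrete, here is a minimal sketch of how a weekly schedule could pick its next run time. It is not Cowork's scheduler: the function name `next_weekly_run` and the Monday 8:00 default are assumptions for illustration.

```python
from datetime import datetime, timedelta


# Hypothetical helper; the name and the Monday 8:00 default are assumptions.
def next_weekly_run(now: datetime, weekday: int = 0, hour: int = 8) -> datetime:
    """Return the next run strictly after `now` (weekday 0 is Monday)."""
    candidate = now.replace(hour=hour, minute=0, second=0, microsecond=0)
    # Move forward 0 to 6 days to land on the requested weekday.
    candidate += timedelta(days=(weekday - now.weekday()) % 7)
    # If today's slot has already passed, wait for next week's.
    if candidate <= now:
        candidate += timedelta(days=7)
    return candidate
```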
More than one thing at a time
Big projects are split into chunks that run in parallel. While Claude drafts, it also researches and organizes. You review polished work.
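The split-and-run-together pattern can be sketched with a plain thread pool. This is a stand-in technique, not a description of how Cowork coordinates its work; the three step functions and `run_project` are hypothetical.

```python
from concurrent.futures import ThreadPoolExecutor


# Hypothetical chunks of one project; real ones would call tools or read files.
def research(topic: str) -> str:
    return f"notes on {topic}"


def draft(topic: str) -> str:
    return f"draft of {topic}"


def organize(topic: str) -> str:
    return f"outline for {topic}"


def run_project(topic: str) -> dict:
    """Run every chunk concurrently and collect the results by name."""
    steps = {"research": research, "draft": draft, "organize": organize}
    with ThreadPoolExecutor() as pool:
        # Submit all chunks first so none waits for another to finish.
        futures = {name: pool.submit(fn, topic) for name, fn in steps.items()}
        # Then gather the results into one package for review.
        return {name: future.result() for name, future in futures.items()}
```

This only works for chunks that don't depend on each other's output; dependent steps would still have to run in order.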

A built-in browser for Cowork
When a task requires opening a site, reading a page, or filling out a form, Claude opens its own browser in the Cowork side panel instead of using yours, so you can keep working.
- No installation needed.
- Separate from your own browser, logins, and tabs.
- Sign in once for every session, or import cookies from your browser to stay signed in (Chrome, Edge, and Firefox on macOS; Firefox on Windows and Linux).
Available in the Cowork desktop app on Pro, Max, Ultra, and Team plans. Enterprise admins manage it in Organization settings → Cowork.
Prompt
Every Monday morning, build last week's marketing readout. Pull web views and signups from Amplitude, and the newsletter, social, and webinar numbers from Marketing/Channel-tracker in Drive. Compare everything to the week before. Slide one: company name and the week. Slide two: awareness metrics with anything that moved more than 10% flagged. Slide three: consideration metrics, same flags. Note any trend worth watching and anything you couldn't pull. Save to Marketing/Weekly in Drive.
Schedule recurring reports, ready for review
Schedule a report once and get it daily, weekly, or monthly. Claude pulls the numbers, compares them to the period before, and builds the deck, so Monday starts with the readout instead of the assembly.
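The comparison step in the sample prompt (flag anything that moved more than 10%, note anything that couldn't be pulled) might look like the sketch below. The function `flag_changes` and the dictionary input shape are assumptions, not what Claude generates.

```python
# Hypothetical helper: each input maps a metric name to its value for one week.
def flag_changes(current: dict, previous: dict, threshold: float = 0.10):
    """Return (flagged, missing): large relative moves and uncomparable metrics."""
    flagged, missing = {}, []
    for name in sorted(current.keys() | previous.keys()):
        now, before = current.get(name), previous.get(name)
        # No value this week, or no nonzero baseline: report it, don't guess.
        if now is None or not before:
            missing.append(name)
            continue
        change = (now - before) / before
        # "More than 10%" is strict, and covers both rises and drops.
        if abs(change) > threshold:
            flagged[name] = change
    return flagged, missing
```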
Reconcile data in spreadsheets
Hand off recurring close work. Point Claude at the folder of regional exports and budget files, and come back to a working spreadsheet with variances flagged and a note on what didn't reconcile.
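As a rough picture of what "variances flagged" and "didn't reconcile" mean, here is a minimal sketch. It assumes export rows of (region, account, amount), a budget keyed by (region, account), and a one-cent tolerance; all of these, and the name `reconcile`, are illustrative.

```python
from collections import defaultdict
from decimal import Decimal


# Hypothetical row layout and tolerance; real exports will differ.
def reconcile(exports, budget, tolerance=Decimal("0.01")):
    """Return (variances, unmatched) for actuals compared with budget."""
    # Sum export rows per (region, account); Decimal avoids float rounding.
    actual = defaultdict(Decimal)
    for region, account, amount in exports:
        actual[(region, account)] += Decimal(amount)

    variances, unmatched = {}, []
    for key in sorted(actual.keys() | budget.keys()):
        # Present on only one side: it can't be reconciled, so note it.
        if key not in actual or key not in budget:
            unmatched.append(key)
            continue
        diff = actual[key] - Decimal(budget[key])
        if abs(diff) > tolerance:
            variances[key] = diff
    return variances, unmatched
```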
Get a first-pass review of every contract at once
Hand off first-pass contract review. Point Claude at the folder of inbound agreements and your playbook, and come back to a memo per contract, with each departure it identifies cited to the clause and any gaps your playbook doesn't cover marked for your review.
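The difference between a departure and a gap can be shown in a few lines. This sketch assumes the hard part (reading each clause and labeling its topic and position) is already done; `review_contract` and its input shapes are hypothetical.

```python
# Hypothetical inputs:
#   clauses maps a clause number to a (topic, position) pair.
#   playbook maps a topic to the set of positions you accept.
def review_contract(clauses: dict, playbook: dict):
    """Return (departures, gaps), each entry cited to its clause number."""
    departures, gaps = [], []
    for number, (topic, position) in clauses.items():
        if topic not in playbook:
            # The playbook is silent on this topic, so a person should decide.
            gaps.append((number, topic))
        elif position not in playbook[topic]:
            # The playbook covers the topic, but this clause falls outside it.
            departures.append((number, topic, position))
    return departures, gaps
```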
Analyze every objection you’ve heard this quarter, in one place
Hand off the read-back. Point Claude at a quarter of call notes and come back to a memo on where every open deal stands, what the customer said was blocking it, and which objections keep coming up, each one quoted from the note it came from.
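A simplified sketch of the roll-up: group objections by theme, rank by frequency, and keep each quote tied to its note. Keyword matching stands in for Claude's reading of the notes, and the themes, keywords, and `rank_objections` name are assumptions.

```python
from collections import defaultdict

# Hypothetical themes and keywords, used only to make the example runnable.
THEMES = {
    "price": ("budget", "expensive"),
    "security": ("security", "compliance"),
}


def rank_objections(notes: dict):
    """Map note name -> lines into [(theme, [(note, quote), ...])], most frequent first."""
    found = defaultdict(list)
    for note, lines in notes.items():
        for line in lines:
            for theme, keywords in THEMES.items():
                if any(word in line.lower() for word in keywords):
                    # Store the exact line with its source so it can be quoted.
                    found[theme].append((note, line))
    return sorted(found.items(), key=lambda item: len(item[1]), reverse=True)
```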
Plugins bundle your tools, knowledge, and workflows into a single install so Claude shows up as a specialist from day one.
Skills
Domain knowledge and best practices baked in
Tools
Claude connects to the tools you already use
Sub-agents
Specialized agents that handle specific tasks end to end
Claude Cowork for marketing
See how Anthropic uses Claude Cowork to gather weekly reviews on a schedule.
Claude Cowork for sales
See how Anthropic uses Claude Cowork to research any account before the first call.
Claude Cowork for legal teams
See how Anthropic uses Claude Cowork to answer questions on past decisions.
Claude Cowork takes real actions on your files and in connected tools. Enterprise admins can configure permissions to match their security needs.
You decide what Claude can access
You choose the folders and tools. Claude is designed to work only within what you choose. Deleting anything needs your approval.
Claude asks before acting
Enable permission settings so Claude shows its plan and waits for your approval before doing anything significant. Redirect or stop it anytime.
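Taken together, these rules (stay inside chosen folders, always confirm deletes, optionally confirm more) can be sketched as one check. This is not Cowork's permission system: `authorize`, the action names, and treating every non-read action as "significant" are assumptions. It needs Python 3.9 or later.

```python
from pathlib import Path


# Hypothetical gate; `approve` is a callback that asks the user and returns a bool.
def authorize(action, target, allowed_folders, approve, ask_first=False) -> bool:
    # Resolve ".." and symlinks so a path can't slip outside an allowed folder.
    path = Path(target).resolve()
    if not any(path.is_relative_to(Path(f).resolve()) for f in allowed_folders):
        return False
    # Deletes always need approval; with ask_first, so does any non-read action.
    if action == "delete" or (ask_first and action != "read"):
        return approve(action, path)
    return True
```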
For Teams & Enterprise
Admins set access by team, manage spend limits, and control tool permissions by department. Activity streams to your SIEM through OpenTelemetry.
Runs where your data lives
Use a Claude account, or access Claude through your own cloud provider: Amazon Bedrock, Gemini Enterprise Agent Platform, or Microsoft Foundry.
“In most AI chat tools, you'd query Slack, then query Databricks, then manually stitch the results together. Cowork can do all of that in a single pass. That's a fundamentally different kind of capability.”
“Cowork helps teams do work at a scale that was hard to justify before. The human role becomes validation, refinement, and decision-making. Not repetitive rework.”

“Our biggest operational pain point wasn't access to information; it was that it was scattered across many tools. Cowork hasn't changed what we do but it has changed how we do it.”
“Now I can write the idea down in Cowork, and Claude will go investigate, build me a document, and I have all the information I need.”
“Cowork gives us the ability to schedule and run tasks even when people are offline, taking busywork off their plates so they can focus on actually being marketers.”
Choose a plan, then start using Claude Cowork.
Pro
Claude Cowork is included in your Pro plan. Perfect for quick tasks like organizing a folder or pulling together a short report.
$17
Per month with annual subscription discount ($200 billed up front). $20 if billed monthly. Claude Cowork consumes limits faster than Chat. For heavy usage, consider upgrading.
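A quick check of the listed Pro prices, before tax and assuming the $17 figure is the annual price rounded to the nearest dollar:

$$
\frac{\$200}{12\ \text{months}} \approx \$16.67\ \text{per month}, \qquad 12 \times \$20 - \$200 = \$40\ \text{saved per year}
$$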
Max
Claude Cowork is included in your Max plan. Great value for everyday use on longer, more complex tasks.
$100
Per month
Ultra
Even more Claude Cowork usage is included in your Ultra plan. Best for power users who hand off work throughout the day.
$200
Per month
Usage limits apply. Prices shown don’t include applicable tax. Prices and plans are subject to change at Anthropic's discretion.
Team
Claude Cowork and the Slack plugin are included with standard and premium seats on your Team plan. Includes self-serve seat management and extra usage at API rates.
$20
Per seat / month. For teams of 2 to 150.
Enterprise
Claude Cowork is included in your Enterprise plan. Admin controls, usage analytics, the Analytics API, and OpenTelemetry observability are available.
Cowork is where you hand Claude real work. It runs on desktop, web, and mobile. Claude works in the files and tools you choose and completes multi-step tasks from start to finish. You define the goal. Claude figures out how to get there.
Every conversation starts as a chat. When a task needs it, Claude uses Cowork’s capabilities, with permission to read, edit, and create files you choose, so it can complete the task rather than just describe how to do it. The unified experience is rolling out across plans; until it reaches your account or organization, you’ll find Cowork next to Chat.
Claude Code is built for software engineering: writing, debugging, and shipping code. It's available as a terminal tool, desktop app, web interface, and mobile app, with integrations for GitHub and popular IDEs like VS Code and JetBrains.
Cowork is built for non-coding knowledge work: research, analysis, document creation, and other multi-step tasks. It uses the same agentic approach as Claude Code.
You can start a task from your phone, and Claude keeps working in the cloud even when your laptop is closed. Check in, redirect, or review the result from anywhere. Available automatically on Pro, Max, Ultra, and Team plans. Enterprise plans can opt in.
Computer use lets Claude interact directly with your screen to open apps, navigate your browser, or run tools. Claude reaches for your plugins and integrations first, falls back to your browser when needed, and only uses your screen as a last resort. This matters because using a direct integration is faster and more precise than navigating through the screen.
When Claude does interact with your screen, it is designed to ask permission before accessing each application. You can see what it's doing and can stop it at any step. Computer use is in research preview for both Cowork and Claude Code.
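That order of preference can be sketched as a short routing function. The `Task` fields, the route labels, and `choose_route` are assumptions for illustration, not Claude's actual decision logic.

```python
from dataclasses import dataclass


# Hypothetical task description.
@dataclass
class Task:
    app: str           # application or service the task needs
    has_web_ui: bool   # whether it can be reached through a browser


def choose_route(task: Task, integrations: set, ask_permission) -> str:
    # First choice: a direct plugin or integration.
    if task.app in integrations:
        return "integration"
    # Fallback: the browser.
    if task.has_web_ui:
        return "browser"
    # Last resort: the screen, and only if the user approves this application.
    if ask_permission(task.app):
        return "screen"
    return "stopped"
```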
Cowork can understand the following file types:
- Documents and text: Word documents (.docx, .doc), PDF files (.pdf), plain text (.txt), Markdown (.md), HTML (.html), JSON (.json), CSV (.csv), TSV (.tsv)
- Spreadsheets: Excel files (.xlsx, .xls, .xlsm)
- Presentations: PowerPoint files (.pptx, .ppt)
- Images: Common formats like .png, .jpg, .jpeg, .gif, .svg, .webp
- Data and config: YAML (.yaml, .yml), XML (.xml), TOML (.toml)
- Notebooks: Jupyter notebooks (.ipynb)
- Code files: Most programming languages, including Python (.py), JavaScript (.js), TypeScript (.ts), React (.jsx, .tsx), Java, C/C++, Go, Rust, Ruby, PHP, SQL, and shell scripts
You can also use plugins to view additional file types.
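To check a folder against this list before handing it off, a small lookup like the sketch below could work. It covers only the extensions spelled out above, so other code files come back as "unlisted" rather than unsupported; `file_category` and the category labels are hypothetical.

```python
from pathlib import Path

# Only the extensions named explicitly in the list; labels are illustrative.
CATEGORIES = {
    "document": {".docx", ".doc", ".pdf", ".txt", ".md", ".html", ".json", ".csv", ".tsv"},
    "spreadsheet": {".xlsx", ".xls", ".xlsm"},
    "presentation": {".pptx", ".ppt"},
    "image": {".png", ".jpg", ".jpeg", ".gif", ".svg", ".webp"},
    "config": {".yaml", ".yml", ".xml", ".toml"},
    "notebook": {".ipynb"},
    "code": {".py", ".js", ".ts", ".jsx", ".tsx"},
}


def file_category(filename: str) -> str:
    """Return the category for a file's extension, ignoring case."""
    suffix = Path(filename).suffix.lower()
    for category, extensions in CATEGORIES.items():
        if suffix in extensions:
            return category
    return "unlisted"
```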
Agentic tasks consume more capacity than regular chat because Claude coordinates multiple sub-agents and tool calls to complete complex work.
Admins can turn Claude Cowork off for their organization anytime in Admin Settings, and can manage Cowork access across teams with role-based access controls.
You don't need the desktop app: Cowork also runs on web and mobile.
The desktop app adds what web and mobile can't reach: the folders and applications on your own computer. If that's where your work lives, start there.
Download the desktop app and hand off your first task in minutes.
