Claude Design
Design your idea with Claude
Describe a visual and Claude builds a first version, on brand. Refine, share, or hand off to the tools you use. You're the designer, start to finish.
Prompt
Find my weakest revenue month from last year and plan a promo to address it. Draft the strategy, generate the campaign assets in Canva, segment my list in HubSpot, and stage the send. Show me everything before anything goes out.
Run your next campaign to grow your business
Dig into your numbers in Intuit QuickBooks, plan a promotion to get sales up, generate branded assets in Canva, and get your next campaign staged in HubSpot. You decide what goes out and when.
Turn a proposal into a one-pager
Make something on brand that a prospect actually wants to open, without waiting on a design queue.
Mock up the flow before it’s a ticket
Turn a rough idea into a clickable flow your team can react to, before anyone writes a spec.
Idea to visual in minutes
Tell Claude what you need. It builds a first version you can react to, and you refine until it's yours.
Build in your design system
Import from GitHub, design files, or your local codebase so Claude can build with your real components. The output looks like your company, not a template.
Move between Claude Design and Claude Code
Pull in your design system from Claude Code with /design-sync, or work directly in Claude Code with /design.
Fine-grained control
Comment on any element, edit text directly, or use the adjustment sliders Claude creates to tune spacing and color. For quick visual changes, use the layout controls to drag, resize, and align elements directly.
From the canvas to the tools you use
Export reliably to PDF and PowerPoint, or send your work to the apps you already use. The list of connectors now includes Adobe, Canva, and more.
Share a link
Every artifact gets a link, private by default until you're ready to share it.
Export it
Download your work in common file types, including PowerPoint, PDF, and HTML.
Pass it on
Send visuals and slides on to the tools you already use and keep going there.
“Adobe’s mission is to empower everyone to create — wherever they choose to work. We're excited to build on our Anthropic collaboration, making it possible for anyone to start their concepts in Claude and use the Adobe for creativity connector to take social posts, presentations, flyers and more from draft to done in Adobe Express. Marketers can also turn an idea from Claude Design into a personalized, on-brand website or email campaign ready to deliver to customers in just a few clicks with Adobe Experience Manager and Adobe Journey Optimizer.”
“At Lovable, we believe the people closest to a problem should have the power to solve it themselves. Through our partnership with Claude Design, we're excited to see even more people sketching out solutions for the world around them. Now they can seamlessly bring those ideas to life inside Lovable as production-ready applications.”
“Replit and Anthropic share a belief that anyone, anywhere should be able to bring their ideas to life with AI. Our mutual goal is to meet builders wherever ideas begin. The Claude Design MCP integration is a natural next step: builders can now design on-brand apps in Claude Design and build, refine, and ship them in Replit, all in one seamless experience.”
“Miro is where teams come together to turn ideas into impactful decisions, on a shared canvas built for collaboration. Connecting with Claude Design means a concept can land on that canvas early, ready for the whole team to refine and build on together. It's been great working with Anthropic to make that first step from idea to alignment feel effortless.”
“Wix has always been a home for designers - we're now excited to be taking that one step further with Anthropic. Claude Design connects seamlessly to Wix Headless, giving designers a straight path to Wix's backend infrastructure without leaving their creative process. The design community can now take their UX vision from first sketch to a fully functional, scalable product - exactly the way they imagined it.”
“At Vercel, we're focused on shortening the path from idea to production. That's why we like Claude Design. Designers and developers can take a first concept all the way to a polished, on-brand interface, then push it straight to Vercel to ship.”
“Generating a deck is the easy part now; making it yours has always been the hard part. Connecting Claude Design to Gamma closes that gap, we built this with Anthropic so anything you design in Claude can move straight into Gamma, fully editable, the moment you want to take it further.”
You can now use Claude Design in any conversation with Claude, including in Claude Code and the Artifacts tab, with Claude Tag coming soon. All of its features, including on-canvas editing, come with it.
The standalone site at claude.ai/design closed on December 14, 2026. Learn how to move your work.
Import from your codebase or from DOCX, PPTX, and XLSX files. Export to PPTX, PDF, or HTML, hand off to Claude Code, or send your work to the apps you already use daily. Learn more about available destinations in the Help Center.
Bring in one or more design systems from a GitHub repo, design files, or raw uploads. Claude builds with your components, checks its output against your design system, and makes corrections before you see it. For larger teams, an admin can approve one standard system and lock down edits so the work matches your company guidelines.
Claude Design connects with Adobe, Canva, Gamma, Lovable, Miro, Replit, Vercel, and Wix, so your designs, prototypes, and files move between the tools your team already uses.
Admins can lock a team to a single approved design system to help keep designs on brand no matter who creates them.
From a Claude Code session on desktop or in the terminal, ask Claude to turn your idea into a design, or use /design to create, edit, and sync design projects.
The new, integrated Claude Design has a revamped Design Systems feature, which you can manage in Settings > Design Systems.
To bring an existing design system over, move it from the Artifacts page in Claude. Learn how to move a design system. After the move, choose “Finish setting up” and Claude reorganizes the files so you can preview and edit them. This step can’t be undone. Each design system becomes an artifact Claude can use in any conversation, including in Claude Code.
You can create a design system in two places. Claude Code works best for organizations with existing React design systems. Any conversation with Claude works best for brand design systems with fonts, colors, and brand guidelines.
Claude Design, Claude Slides, Claude Docs, Claude Whiteboards, and Claude Sheets come with every plan, Free included. Claude Whiteboards and Claude Sheets are rolling out now, so you may not see them yet. On the Free plan, boards can’t be shared by link or invite.
Paid plans add Claude Data.
Team and Enterprise also get Claude Motion. See pricing for what’s in each plan.
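The plan tiers above stack on one another, and a small sketch can make that easier to see. The function name and plan labels are hypothetical and are not part of any Claude API. "other_paid" is a stand-in for any paid plan that isn't Team or Enterprise, and the sketch assumes Team and Enterprise count as paid plans. It leaves out rollout timing and the Free plan's limits on sharing boards.

```python
# Illustrative only: every name here is hypothetical, not a Claude API.
EVERY_PLAN = frozenset({"Design", "Slides", "Docs", "Whiteboards", "Sheets"})
PAID_EXTRAS = frozenset({"Data"})
TEAM_EXTRAS = frozenset({"Motion"})


def included_products(plan: str) -> frozenset:
    """Return the products a plan includes, following the tiers on this page."""
    if plan == "free":
        return EVERY_PLAN
    if plan == "other_paid":  # hypothetical label: paid, not Team or Enterprise
        return EVERY_PLAN | PAID_EXTRAS
    if plan in ("team", "enterprise"):
        # Assumption: Team and Enterprise are paid plans, so they also get Data.
        return EVERY_PLAN | PAID_EXTRAS | TEAM_EXTRAS
    raise ValueError(f"unknown plan: {plan}")


# What Team adds on top of Free.
print(sorted(included_products("team") - included_products("free")))
# prints ['Data', 'Motion']
```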
Claude Design, Claude Slides, Claude Docs, and Claude Data are on by default today. Claude Sheets, Claude Whiteboards, and Claude Motion will be on by default starting January 6, 2027, and admins can turn them on sooner or keep them off.
The exceptions are organizations that are HIPAA-enabled, have organization-wide zero data retention (ZDR), or use customer-managed encryption keys (CMEK). For those organizations, nothing turns on by default, and some artifact types aren’t available. Claude Whiteboards also isn’t available to organizations with K-12 terms or a hybrid deployment.
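These defaults depend on both the date and the organization's setup, so a minimal sketch of the rules may help admins see what to expect. The Org class, its fields, and default_on are hypothetical names, not real settings or a Claude API. The sketch assumes the organization's plan includes all seven products and that no admin has changed a setting.

```python
# Illustrative only: every name here is hypothetical, not a Claude API.
from dataclasses import dataclass
from datetime import date

ON_TODAY = {"Design", "Slides", "Docs", "Data"}
ON_LATER = {"Sheets", "Whiteboards", "Motion"}
LATER_DATE = date(2027, 1, 6)


@dataclass(frozen=True)
class Org:
    hipaa: bool = False   # HIPAA-enabled
    zdr: bool = False     # organization-wide zero data retention
    cmek: bool = False    # customer-managed encryption keys
    k12: bool = False     # K-12 terms
    hybrid: bool = False  # hybrid deployment


def default_on(org: Org, today: date) -> set:
    """Products on by default, assuming no admin overrides and a full plan."""
    # Nothing turns on by default for these organizations, whatever the date.
    if org.hipaa or org.zdr or org.cmek:
        return set()
    enabled = set(ON_TODAY)
    if today >= LATER_DATE:
        enabled |= ON_LATER
    # Whiteboards isn't available under K-12 terms or a hybrid deployment.
    if org.k12 or org.hybrid:
        enabled.discard("Whiteboards")
    return enabled


print(sorted(default_on(Org(k12=True), date(2027, 1, 6))))
# prints ['Data', 'Design', 'Docs', 'Motion', 'Sheets', 'Slides']
```

The HIPAA, ZDR, and CMEK check comes first because it overrides the date entirely, while the K-12 and hybrid check removes only Whiteboards.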
Artifacts, including work made with Claude Design, Claude Slides, and Claude Docs, count toward your plan's usage limits, like the rest of your work with Claude. Larger requests, such as a full deck or design, use more of your limit than a typical message. See the Help Center for current details.
