Give Claude more

Hand Claude a task, not just a question. Tackle routines, tangled ideas, and big projects.

01

Take tasks off your desk

Ask Claude for more than an answer: have it mine data, pull information together, or write a first draft. Get time back to make the call.

02

Turn ideas into something real

Bring in a half-formed idea and get back a polished deck, working prototype, financial model, or draft you can edit and put your name on.

03

Extend what you can do

Build on your ideas, clarify problems, uncover insights, extend your reasoning, and take on work you couldn’t get to before.

Hand off tasks on the go or on a schedule, steer from anywhere, and edit anything before it goes out. See how people collaborate with Claude. Browse connectors for the tools you already use.

8:00 AM · Product

Keep up with meetings all day

Claude reads each transcript, pulls action items and owners into one list, posts it for the team in Slack, and follows up on open items before the next meeting on your Google Calendar.

After each of my meetings this week, read the transcript and pull out action items and owners. Post a running list to my team channel and remind owners two days before the next meeting if their item’s still open.

Opus High
Splitting decisions from action items first
Google Calendar: Check the week’s meetings, next team sync Thursday
Slack: Post the running list to #product-team
Now standing: after every meeting this week

Pull customer feedback from Slack, email, and support from the last week. Group it into themes with counts, tie each to a roadmap item, and post the digest to my team channel.

Opus High
Matching themes to roadmap items before counting
Slack: Read 128 messages in #feedback, Aug 24–30
Gmail: Read 46 support threads and survey replies
Microsoft Word: Write the digest, what-to-watch first

Every Monday, pull last week’s web, ad, and channel numbers from Amplitude and BigQuery, compare to the week before, flag anything that moved more than 10%, and put it in a deck I can review before it goes out.

Opus High
Deciding which moves clear the 10% bar
Amplitude: Pull web views and sign-ups, Aug 17–23
Google BigQuery: Pull ad, email, and social against Aug 10–16
Microsoft PowerPoint: Build seven slides, one per channel
Now standing: Mondays before stand-up
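
The 10% check in this request comes down to a week-over-week comparison. Here is a minimal sketch of that arithmetic, not how Claude does it internally. The function name, metric names, and numbers are hypothetical, and it assumes both weeks have already been pulled into plain dictionaries.

```python
def flag_moves(last_week, prior_week, threshold=0.10):
    """Hypothetical helper: return metrics that moved more than the threshold."""
    flagged = {}
    for metric, current in last_week.items():
        previous = prior_week.get(metric)
        if not previous:
            # Missing or zero baseline: the ratio is undefined, so surface it as None.
            flagged[metric] = None
            continue
        change = (current - previous) / previous
        # abs() catches drops as well as jumps; exactly 10% is not "more than" 10%.
        if abs(change) > threshold:
            flagged[metric] = change
    return flagged


# Made-up numbers, for illustration only.
prior = {"web_views": 1000, "sign_ups": 200, "ad_clicks": 500}
latest = {"web_views": 1050, "sign_ups": 150, "ad_clicks": 600}
print(flag_moves(latest, prior))  # {'sign_ups': -0.25, 'ad_clicks': 0.2}
```

Web views moved only 5%, so they stay off the list. A metric with no baseline is flagged rather than skipped, which leaves the decision with the person reviewing the deck.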

Build a social set for the Fall Readout using our brand guidelines. Three 4:5 posts — a stat, a headline, and a trend — as one proof sheet.

Opus High
Reading the brand guidelines before designing anything
Google Drive: Open Brand-guidelines.pdf
Google Drive: Deliver the proof sheet, three 4:5 posts

Read every reply in my Gmail label [survey] and the #brand-mentions Slack channel from the last 30 days. Group the feedback into themes, count how often each comes up, and tell me what to prioritize.

Opus High
Sorting replies from chatter before counting anything
Gmail: Read 214 replies in [survey], Jul 27 – Aug 25
Slack: Read 183 mentions in #brand-mentions
Microsoft Word: Write the readout, priorities first

I’ve got a call with Meridian at 2 and I know nothing about it.

Opus High

There are three Meridians in the CRM — the health one has a meeting on your calendar today. Want the whole account history, or just what’s changed since the last call?

That one. Enough that I don’t look unprepared.

Working out which Meridian is on today’s calendar, and who’s on the invite
Salesforce: Pull the account history and open deals
Slack: Read the deal thread, Jun 30 – Aug 14
Microsoft Word: Write the brief

Put together the QBR for Northfield.

Opus High

Q2 just closed — that one, or the quarter in flight? And is this for their exec team or ours?

Q2. Ours.

Reading the closed quarter, not the live one
Salesforce: Pull seat and usage exports
Microsoft Excel: Compare against Q1
Microsoft PowerPoint: Build five slides

Read my last week of call transcripts and notes, then update the matching Salesforce opportunities: next steps, notes, methodology, and competition. Show me the changes before saving.

Opus High
Matching five transcripts to three open opportunities
Gong: Read the week’s call transcripts and notes
Microsoft Word: Draft 11 field updates, nothing saved

Check this job description against our leveling guide. Give me back an edited version and an interview kit.

Opus High
Reading the draft against the guide, clause by clause
Google Drive: Check the draft against leveling guide v4
Microsoft Word: Mark seven changes (three leveling, four fairness)
Microsoft Word: Add the interview kit

Turn the engagement survey export into the exec readout, same shape as last wave.

Opus High
Using the People readout skill, so the shape matches last wave
Google Drive: Read 612 responses and 384 comments
Microsoft PowerPoint: Code the comments, build five slides

Run the merit analysis on this comp data against the budget, then generate a comp letter for each employee from the template.

Opus High
Working out which increases sit above guideline
Microsoft Excel: Run 751 eligible staff against the 3.0% pool
Microsoft Excel: Flag seven rows, hold four decisions
Microsoft Word: Draft 738 comp letters
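
To show what a merit check like this might involve, here is a small sketch. It assumes the 3.0% pool means 3.0% of eligible payroll; the 5% guideline cap, the field names, and the three employee rows are hypothetical.

```python
from decimal import Decimal

POOL_RATE = Decimal("0.030")     # 3.0% pool, assumed to apply to eligible payroll
GUIDELINE_CAP = Decimal("0.05")  # hypothetical per-person guideline


def merit_check(staff):
    """Hypothetical helper: return (pool remaining, ids above guideline)."""
    payroll = sum(row["salary"] for row in staff)
    proposed = sum(row["increase"] for row in staff)
    # A negative result means the proposed increases overspend the pool.
    remaining = payroll * POOL_RATE - proposed
    above = [
        row["id"]
        for row in staff
        if row["increase"] > row["salary"] * GUIDELINE_CAP
    ]
    return remaining, above


# Made-up rows, for illustration only.
staff = [
    {"id": "A", "salary": Decimal("100000"), "increase": Decimal("3000")},
    {"id": "B", "salary": Decimal("80000"), "increase": Decimal("4800")},
    {"id": "C", "salary": Decimal("120000"), "increase": Decimal("2400")},
]
remaining, above = merit_check(staff)
print(remaining, above)  # -1200.000 ['B']
```

Here the pool is 9,000 and the proposed increases total 10,200, so the plan is over by 1,200, and the 6% increase for B is the row to review.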

Research case law on this issue in our jurisdiction. Verify citations against CourtListener, summarize the controlling precedent, and draft a memo on how it applies to our matter.

Opus High
Reading the cases before citing them, not the other way round
CourtListener: Pull the cases, verify all three citations
Microsoft Word: Draft the memo, precedent first

Pull every document tagged to the witness in Everlaw, build a chronology of key events, and put deposition questions in a spreadsheet, organized by topic, one row per question, with the supporting document cited and a column to mark each one covered.

Opus High
Chronology first — the questions fall out of the timeline
Everlaw: Read 187 tagged documents, Jun 2024 – Jul 2025
Microsoft Excel: Lay out 19 questions across five topics

The Northfield MSA came back. Check it against our playbook and mark it up.

Opus High
v2 differs from v1 in nine places — six of them substantive
Google Drive: Open Legal/Playbook.docx
Microsoft Word: Redline four clauses, flag two the playbook doesn’t cover

Connect to my analytics data and build a product metrics dashboard: DAU/WAU, weekly retention, funnel conversion, and feature adoption. Explain any trends I should pay attention to this week.

Opus High
Checking this week against last before charting
Google BigQuery: Pull DAU/WAU, retention, and funnel, Aug 24–30
Google Sheets: Read the feature-adoption export
Build the dashboard, one chart per metric
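
Two of these metrics can be sketched in a few lines. This is one common reading, and teams define them differently: it assumes DAU/WAU is the last day’s distinct users over the trailing seven days’ distinct users, and weekly retention is the share of last week’s users who came back this week. The function names, the year, and the events are hypothetical.

```python
from datetime import date, timedelta


def active_users(events, start, end):
    """Hypothetical helper: distinct users with an event in [start, end]."""
    return {user for user, day in events if start <= day <= end}


def weekly_metrics(events, end):
    """Hypothetical helper: return (DAU/WAU, weekly retention) for the week ending on `end`."""
    week_start = end - timedelta(days=6)
    dau = active_users(events, end, end)
    wau = active_users(events, week_start, end)
    # The prior week is the seven days immediately before week_start.
    prior = active_users(
        events, week_start - timedelta(days=7), week_start - timedelta(days=1)
    )
    # Return None rather than divide by zero when a window is empty.
    stickiness = len(dau) / len(wau) if wau else None
    retention = len(prior & wau) / len(prior) if prior else None
    return stickiness, retention


# Made-up (user, day) events; the year is an assumption.
events = [
    ("a", date(2025, 8, 20)), ("b", date(2025, 8, 21)),
    ("a", date(2025, 8, 25)), ("d", date(2025, 8, 26)),
    ("e", date(2025, 8, 27)), ("a", date(2025, 8, 30)),
    ("c", date(2025, 8, 30)),
]
print(weekly_metrics(events, date(2025, 8, 30)))  # (0.5, 0.5)
```

Using sets means a user who shows up several times in a window is counted once.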

8:00 AM · Finance

Build a comps table in minutes, ahead of a meeting

Claude pulls the transcript and filing, extracts guidance and KPIs, compares to consensus, and hands you a PowerPoint slide with the comps table in Excel behind it.

Pull the latest earnings transcript and 10-Q for Dunhollow. Extract guidance, key KPIs, and commentary, compare to last quarter, and build a comps table against these peers.

Opus High
Separating the price beat from the volume story
Google Drive: Read the Q3 transcript and the 10-Q
Microsoft Excel: Build the comps table against five peers
Microsoft PowerPoint: Build the slide, comps table behind it

11:00 AM · Finance

Reconcile every region into one summary before lunch

Keep your data clean. Ask Claude to reconcile regional exports, each in its own format, into one consolidated summary in Claude for Excel, with variances flagged for review.

Here are this month’s regional actuals exports. Reconcile them into one summary, flag any variances against budget, and note anything that doesn’t tie out.

Opus High
Two exports, two different shapes — mapping them first
Microsoft Excel: Read the NA and EMEA actuals
Microsoft Excel: Convert EMEA at the July average, 1.088
Microsoft Excel: Consolidate and flag three variances
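
The map, convert, consolidate, and flag steps can be sketched as follows. This is an illustration rather than Claude’s actual workflow. It assumes 1.088 is a USD-per-EUR rate; the column names, accounts, amounts, and 5% tolerance are hypothetical.

```python
from collections import defaultdict
from decimal import Decimal

USD_PER_EUR = Decimal("1.088")  # assumption: July average, USD per EUR
TOLERANCE = Decimal("0.05")     # hypothetical variance threshold


def consolidate(na_rows, emea_rows):
    """Map two differently shaped exports onto one {account: USD total} summary."""
    totals = defaultdict(Decimal)
    for row in na_rows:
        totals[row["account"]] += Decimal(row["actual_usd"])
    for row in emea_rows:
        # EMEA uses different (hypothetical) headers and needs converting.
        totals[row["Cost line"]] += Decimal(row["Amount EUR"]) * USD_PER_EUR
    return dict(totals)


def flag_variances(totals, budget):
    """Return {account: actual - budget} where the gap exceeds the tolerance."""
    flagged = {}
    # The union of keys also catches accounts present on only one side.
    for account in sorted(totals.keys() | budget.keys()):
        planned = budget.get(account, Decimal(0))
        variance = totals.get(account, Decimal(0)) - planned
        if abs(variance) > abs(planned) * TOLERANCE:
            flagged[account] = variance
    return flagged


# Made-up rows, for illustration only.
na = [
    {"account": "Travel", "actual_usd": "12000"},
    {"account": "Software", "actual_usd": "30000"},
]
emea = [
    {"Cost line": "Travel", "Amount EUR": "5000"},
    {"Cost line": "Software", "Amount EUR": "10000"},
]
budget = {"Travel": Decimal("15000"), "Software": Decimal("40000")}
print(flag_variances(consolidate(na, emea), budget))  # {'Travel': Decimal('2440.000')}
```

Decimal avoids binary rounding drift in the currency math, and an account with no budget line is flagged as something that doesn’t tie out.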

12:00 PM · Finance

Update your H2 budget for your leadership check-in

Keep your budget up to date. Work with Claude to roll H2 numbers forward with a new headcount plan in Claude for Excel. It flags every changed cell with a note.

Roll the H2 budget with the new headcount plan.

Opus High

There are two headcount plans in the folder — v3 is newer, but v2 still carries the contractor lines. Which is the plan of record?

v3. Contractors moved to the ops budget.

Google Drive: Open headcount-plan-v3.xlsx
Microsoft Excel: Re-phase H2, flag every cell I touched

“I gave Claude a call transcript, a couple of knowledge-based articles, and the first output was amazing. It genuinely felt like it was my voice. I felt that I was working with a strategic partner.

We had a hospitality business that was struggling with their revenue in terms of where can we find cost savings? Claude was able to take the reporting from the historical standpoint and say, here’s where we see your best performing weekends. Here are the weekends that were not performing as well. That is something so far beyond my typical role as a CSM. My customers are saying like, this is the best conversation I’ve ever had with HubSpot.”

Sarah Caruthers

Senior Customer Success Manager, HubSpot

01

You don’t need the right words

Say what you need, like you’d tell a colleague. Claude works out the steps, flags when it needs your attention, and hands back the file.

02

You have control and the final say

In Word and Excel, changes show as tracked edits or highlighted cells so you can review them. Claude cites sources and, if you prefer, asks before it acts.

03

You don’t need to start over

Claude keeps context, projects, and preferences, repeats a saved skill your way, and runs a scheduled task without being asked.

Get it done

  • Quick answers or long tasks: Ask something quick, or hand off a long, complex task that keeps running after you close your laptop.
  • Parallel tasks: Run several tasks with Claude at the same time.
  • Frontier intelligence: Access Claude’s latest models for reasoning, coding, and writing.
  • Scheduled tasks: Set up work that Claude repeats on a schedule you choose.
  • Voice: Talk to Claude instead of typing.
  • Finished, editable work: Get polished, editable files, ready for your review.
  • Artifacts: Get shareable, on-brand designs, slides, and documents. Edit them yourself or tell Claude what to change.
  • Interactive visuals: Build charts, diagrams, and interactive visuals right in the conversation.

Access tools

  • The web: Search the web for current information.
  • Connected apps: Connect the apps you already use, including interactive MCP apps.
  • Files and folders: Work with the files and folders already on your desktop.
  • Browser use: Browse and act on the web through Claude in Chrome and the built-in browser.
  • Computer use: Let Claude see and use your screen (beta).

Make it yours

  • Skills: Teach Claude new skills, record them, and share them with your team.
  • Plugins: Add plugins from the marketplace to extend what Claude can do.
  • Custom plugins and MCPs: Build your own plugins and MCPs, including local desktop extensions.

Stay in control

  • Permissions control: Turn on permissions settings so Claude shows its plan and waits for your approval. Redirect or stop it anytime.
  • Access controls: Claude is designed to work in the folders and tools you allow, and by default asks before permanently deleting files.
  • Administrative tools for Team and Enterprise: Admins set access by team, manage spend limits, and control tool permissions by department. Activity streams to your SIEM through OpenTelemetry.
  • Cloud providers: Use a Claude account, or access Claude through your own cloud provider on Amazon Bedrock, Gemini Enterprise Agent Platform, or Microsoft Foundry.

Work where you want

  • Desktop, web, mobile: Use Claude on the web, on desktop, or on your phone.
  • Claude in Chrome: Claude lives inside Chrome, ready wherever you browse.
  • Claude for Microsoft 365: Claude lives inside the Microsoft 365 apps you already use.
  • Claude Tag: Work with Claude directly in Slack. Tag Claude and it gets things done. Available on Team and Enterprise plans.

Don’t start over

  • Memory: Claude remembers context from past conversations.
  • Projects: Keep context, instructions, and files organized by project.
  • Instructions for Claude: Set preferences that apply across every conversation.

What is Claude?

Claude is more than an AI assistant: it’s a helpful, intuitive, and powerful collaborator you can put to work on real tasks, not just questions. Point it to the files and tools you want it to access, describe a goal or outcome in plain language, and it gets to work. It can produce real files like documents, spreadsheets, and slides that you review, edit, and sign off on.

What kind of work can I hand off?

Claude can take on a wide range of work, from routine tasks like updating metrics or consolidating feedback and data to surface what really needs your opinion, to large projects like audits. Other common use cases include writing first drafts and editing; creating briefs from meeting notes or account records; reconciling data from different sources and pulling it into a spreadsheet or dashboard; and turning information into slides and presentations. Not sure where to start or what it can do? Ask Claude.

Claude also works directly in other apps: in Slack via Claude Tag, in Microsoft 365 services, and on the web through Claude in Chrome. For coding, see Claude Code.

What happened to Claude Cowork?

Claude Cowork and chat are now integrated within Claude.ai. Everything is where you left it: your chats, projects, artifacts, connectors, and skills. Open the app and pick up where you left off.

What apps does Claude work with?

Through connectors, Claude links to many tools, databases, and applications so it can do more relevant work. Visit the Connectors page to see if the service you want to use is available.

What kind of files can Claude read, create, edit, and analyze?

Claude can understand the following file types:

  • Documents and text: Word documents (.docx, .doc), PDF files (.pdf), Plain text (.txt), Markdown (.md), HTML (.html), JSON (.json), CSV (.csv), TSV (.tsv)
  • Spreadsheets: Excel files (.xlsx, .xls, .xlsm)
  • Presentations: PowerPoint files (.pptx, .ppt)
  • Images: Common formats like .png, .jpg, .jpeg, .gif, .svg, .webp
  • Data and config: YAML (.yaml, .yml), XML (.xml), TOML (.toml)
  • Notebooks: Jupyter notebooks (.ipynb)
  • Code files: Pretty much any programming language, including Python (.py), JavaScript (.js), TypeScript (.ts), React (.jsx, .tsx), Java, C/C++, Go, Rust, Ruby, PHP, SQL, and shell scripts

You can also use connectors to view additional files.

Do I need the desktop app?

No. Claude runs on web and mobile (iOS and Android). The desktop app is available for macOS, Windows, Windows (arm 64) and adds what web and mobile can’t reach: the folders and applications on your own computer. If that’s where your work lives, start there. To explore all app options, visit the Download page.

Can I assign tasks from my phone?

Yes. Start a task from your phone, and Claude keeps working in the cloud even when your laptop is closed. Check in, redirect, or review the result from anywhere. This is available automatically on Pro, Max, Ultra, and Team plans. Enterprise plans can opt in.

How much does Claude cost?

Claude plans are available for personal, team, and enterprise use, and they vary in usage and cost. To choose the plan that’s right for you, visit the Pricing page.

Claude works with you to tackle your most complex challenges.