@Claude

Tag Claude in Slack

@Claude reads threads, understands the full context, and reacts in real time so your team moves forward together. Bring Claude into your channel.

Available for Claude Enterprise and Team customers in Slack.

Coming soon to Microsoft Teams

Tag @Claude in Teams, where it will read the conversation, understand context, and respond in real time.

Tag Claude into any Slack thread, no matter how long or messy. It responds to the context, decisions, and open questions it finds there to help busy teams get more done.

Tag it in

Mention @Claude in any thread or channel and it picks up the context everyone already shares. Ask it to run the numbers, file a ticket, or organize a chaotic chat into action items. It reads the room and does the work.

Set a schedule or let it run long tasks

Give @Claude standing instructions and it keeps working without needing another mention. Ask it to watch a channel, run a weekly digest, flag anything urgent, or page the right person.
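
One way to picture a standing instruction is as a trigger paired with an action. This is a minimal sketch of that idea, not how Claude is built: the Event and StandingInstruction types, the on_keyword, weekly, and due_actions helpers, the hourly clock tick, and the channel names are all hypothetical, and plain keyword matching stands in for Claude's own judgment of what counts as urgent.

```python
from dataclasses import dataclass
from datetime import datetime
from typing import Callable, List, Optional


# All names below are hypothetical, not a Claude or Slack API.
@dataclass
class Event:
    channel: str
    time: datetime
    text: Optional[str] = None  # None marks an hourly clock tick (assumption)


@dataclass
class StandingInstruction:
    channel: str
    trigger: Callable[[Event], bool]
    action: str


def on_keyword(word: str) -> Callable[[Event], bool]:
    # Fires on messages containing the word; a crude stand-in for judgment.
    return lambda e: e.text is not None and word.lower() in e.text.lower()


def weekly(weekday: int, hour: int) -> Callable[[Event], bool]:
    # Fires on the clock tick for a given weekday (Monday is 0) and hour.
    return lambda e: (
        e.text is None and e.time.weekday() == weekday and e.time.hour == hour
    )


def due_actions(rules: List[StandingInstruction], event: Event) -> List[str]:
    # No mention is checked: matching the channel and trigger is enough.
    return [r.action for r in rules if r.channel == event.channel and r.trigger(event)]


rules = [
    StandingInstruction("#support", on_keyword("outage"), "page on-call"),
    StandingInstruction("#support", weekly(4, 16), "post weekly digest"),
]

message = Event("#support", datetime(2024, 1, 3, 9), "Possible OUTAGE in checkout")
print(due_actions(rules, message))  # ['page on-call']
```

Treating messages and clock ticks as the same kind of event lets one loop cover both watching a channel and running on a schedule.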

It jumps in, and can tag you back

@Claude doesn't wait to be asked. It surfaces the thread that went quiet, posts when the deploy is live, and flags the decision that needs your call.

Claude in Slack can share work in the format your team needs, right in the thread.

Watch what matters

@Claude can take on the channel work your team never had bandwidth for: monitoring backlogs, triaging alerts, and surfacing what needs human review, so tasks that keep getting pushed back finally get done.

See what @Claude can do for your team.

The longer Claude works with your team, the more it understands how your organization thinks, how decisions get made, and who owns what.

Memory across threads and days within a channel

Claude can draw on previous conversations and channel-scoped memory for context. What happened in Monday's standup can still be referenced on Thursday, without anyone repeating it.
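
To show what "channel-scoped" can mean in practice, here is a small sketch that files notes by channel rather than by thread. It is an illustration under stated assumptions, not Claude's memory system: the ChannelMemory class, its remember and recall methods, the substring search, and the sample notes are all hypothetical.

```python
from collections import defaultdict
from datetime import date
from typing import Dict, List, Tuple


class ChannelMemory:
    """Hypothetical store: shared across threads, isolated between channels."""

    def __init__(self) -> None:
        # channel -> list of (day, thread, note)
        self._notes: Dict[str, List[Tuple[date, str, str]]] = defaultdict(list)

    def remember(self, channel: str, thread: str, day: date, note: str) -> None:
        self._notes[channel].append((day, thread, note))

    def recall(self, channel: str, keyword: str, as_of: date) -> List[str]:
        # Ignores the thread, so notes carry across threads and days,
        # but reads only this channel. Substring search is an assumption.
        return [
            note
            for day, _thread, note in self._notes.get(channel, [])
            if day <= as_of and keyword.lower() in note.lower()
        ]


memory = ChannelMemory()
monday, thursday = date(2024, 1, 1), date(2024, 1, 4)
memory.remember("#eng", "standup", monday, "Release moved to Friday")

print(memory.recall("#eng", "release", thursday))    # ['Release moved to Friday']
print(memory.recall("#sales", "release", thursday))  # []
```

Because the channel is the lookup key, Monday's note is available on Thursday from any thread in #eng, while a query from #sales finds nothing.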

A shared resource in your channel

Claude surfaces what matters to the whole channel, not just the person who asked. Everyone sees the work, and anyone can build on it.

Proactive action without being asked

Set a standing instruction once. Claude watches the channel, runs routines, flags what's urgent, and tags you back when something needs a decision.

Works alongside you in your tools

Shape how Claude works in each channel with skills and instructions. Give it access to tools and data to take action on your behalf and post results.

Runs tasks that take days

Hand Claude a complex task and it works while you move on to other projects. It follows up, asks for input, or comes back when it's done.

Configure tools with an API using Agent Identity. Claude can query, act, and report back in the thread where the work is happening.

Claude acts under its own identity in your systems. Admins configure access once; everyone else just types @Claude.

Customizable identities for granular governance

Claude has its own account in your systems, not a borrowed login. Every use of a credential is logged, so "what did Claude do, and who asked for it?" always has an answer.
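
The question is answerable when each log entry records the acting identity and the requester separately. A minimal sketch of such a record follows; the AuditEntry fields, the AuditLog class, and the account, user, and credential names are hypothetical and do not describe the product's actual log format.

```python
from dataclasses import dataclass
from datetime import datetime, timezone
from typing import List


# Hypothetical schema, not the product's log format.
@dataclass(frozen=True)
class AuditEntry:
    at: datetime
    actor: str         # the agent's own account, never the requester's login
    requested_by: str  # the person who asked
    credential: str    # name of the credential used, not its secret value
    action: str


class AuditLog:
    def __init__(self, agent_account: str) -> None:
        self._agent = agent_account
        self._entries: List[AuditEntry] = []

    def record(self, requested_by: str, credential: str, action: str) -> AuditEntry:
        # Appends one timestamped entry per credential use.
        entry = AuditEntry(
            datetime.now(timezone.utc), self._agent, requested_by, credential, action
        )
        self._entries.append(entry)
        return entry

    def who_asked(self, action: str) -> List[str]:
        # Returns requesters for an action, oldest first.
        return [e.requested_by for e in self._entries if e.action == action]


log = AuditLog("claude-agent")
log.record("dana", "ticketing-key", "file ticket")
log.record("ravi", "metrics-key", "run query")
print(log.who_asked("file ticket"))  # ['dana']
```

With a borrowed login, actor and requested_by would collapse into one value, and the log could no longer tell a person's own actions from those the agent took for them.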

Add it per channel

Decide which tools Claude can reach and read. Confine sensitive connectors to a single private channel, or enable broader access for specific tools and resources. Adjust access at any time from the admin console.
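
Per-channel access can be pictured as an allowlist that maps each tool to the channels where it may be used. This is a sketch only, since the real settings live in the admin console: the policy table, the ANY_CHANNEL wildcard, the can_use helper, the tool and channel names, and the deny-by-default rule are all assumptions made for illustration.

```python
from typing import Dict, Set

ANY_CHANNEL = "*"  # hypothetical wildcard for broadly enabled tools

# Hypothetical policy: tool name -> channels allowed to use it.
policy: Dict[str, Set[str]] = {
    "payroll": {"#finance-private"},  # sensitive: confined to one channel
    "issue-tracker": {ANY_CHANNEL},   # broad access
}


def can_use(rules: Dict[str, Set[str]], tool: str, channel: str) -> bool:
    # Assumption: a tool with no entry is denied everywhere.
    allowed = rules.get(tool, set())
    return ANY_CHANNEL in allowed or channel in allowed


print(can_use(policy, "payroll", "#finance-private"))  # True
print(can_use(policy, "payroll", "#general"))          # False
print(can_use(policy, "issue-tracker", "#general"))    # True
```

In this sketch the check runs on every request, so an edit to the table applies to the very next call.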

Claude Tag | Add @Claude in any Slack thread